# The MCP Registry
Source: https://modelcontextprotocol.io/registry/about

> [!NOTE]
>
> The MCP Registry is currently in preview. Breaking changes or data resets may occur before general availability. If you encounter any issues, please report them on [GitHub](https://github.com/modelcontextprotocol/registry/issues).

The MCP Registry is the official centralized metadata repository for publicly accessible MCP servers, backed by major trusted contributors to the MCP ecosystem such as Anthropic, GitHub, PulseMCP, and Microsoft.

The MCP Registry provides:

* A single place for server creators to publish metadata about their servers
* Namespace management through GitHub, DNS, or HTTP verification
* A REST API for MCP clients and aggregators to discover available servers
* Standardized installation and configuration information

Server metadata is stored in a standardized [`server.json` format](https://github.com/modelcontextprotocol/registry/blob/main/docs/reference/server-json/draft/server.schema.json), which contains:

* The server's unique name (e.g., `io.github.user/server-name`)
* Where to locate the server (e.g., npm package name, remote server URL)
* Execution instructions (e.g., command-line args, env vars)
* Other discovery data (e.g., description, server capabilities)
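
As a rough sketch, the four kinds of metadata above might fit together as follows. The values, such as the `WEATHER_API_KEY` variable, are sample data. The linked schema is the authority on the actual structure.

```python
import json

# Example server.json content with sample values.
server = {
    # Unique name
    "name": "io.github.user/server-name",
    # Discovery data
    "description": "Looks up weather forecasts",
    "version": "1.2.0",
    "packages": [
        {
            # Where to locate the server
            "registryType": "npm",
            "identifier": "weather-mcp",
            # Execution instructions
            "environmentVariables": [{"name": "WEATHER_API_KEY"}],
        }
    ],
}

# Serialize the metadata to JSON text.
server_json = json.dumps(server, indent=2)
print(server_json)
```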

## The MCP Registry Ecosystem

The MCP Registry is one part of a larger ecosystem of package registries, server developers, downstream aggregators, and host applications:

![The MCP Registry ecosystem](https://mintcdn.com/mcp/TuKtsYL1h-25zu1M/registry/ecosystem-diagram.excalidraw.svg?fit=max\&auto=format\&n=TuKtsYL1h-25zu1M\&q=85\&s=7e700f8b72398e303666dfe17ed3d25b)

### Relationship with Package Registries

Package registries, such as npm, PyPI, and Docker Hub, host packages with code and binaries.

The MCP Registry hosts metadata that points to those packages.

For example, a `weather-mcp` package could be hosted on npm, and metadata in the MCP Registry could map the "weather v1.2.0" server to `npm:weather-mcp`.
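
A minimal sketch of that indirection, assuming a hypothetical in-memory `INDEX` and a `resolve` helper, is a lookup that returns a pointer to a package rather than the package itself:

```python
# Hypothetical index: (server name, version) -> (package registry, package name).
INDEX = {
    ("weather", "1.2.0"): ("npm", "weather-mcp"),
}


def resolve(name: str, version: str) -> str:
    """Hypothetical helper: return a package reference, not the code."""
    registry, package = INDEX[(name, version)]
    return f"{registry}:{package}"


print(resolve("weather", "1.2.0"))  # prints npm:weather-mcp
```

Downloading and running the code is left to the package registry and its tooling.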

The [Package Types guide](./package-types) lists the supported package types and registries. More package registries may be supported in the future based on community demand. If you are interested in building support for a package registry, please [open an issue](https://github.com/modelcontextprotocol/registry).

### Relationship with Server Developers

The MCP Registry supports both open-source and closed-source servers. Server developers can publish their server's metadata to the registry as long as the server's installation method is publicly available (e.g., an npm package or a Docker image on a public registry) *or* the server itself is publicly accessible (e.g., a remote server that is not restricted to private networks).

The MCP Registry **does not** support private servers. Private servers are those that are only accessible to a narrow set of users. For example, servers published on a private network (like `mcp.acme-corp.internal`) or on private package registries (e.g. `npx -y @acme/mcp --registry https://artifactory.acme-corp.internal/npm`). If you want to publish private servers, we recommend that you host your own private MCP registry and add them there.
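
The eligibility rule can be sketched as a single condition. The `Server` type, its flags, and `can_publish` are hypothetical names used only to restate the policy; they do not describe how the registry checks submissions.

```python
from dataclasses import dataclass


@dataclass(frozen=True)
class Server:
    """Hypothetical summary of how a server can be reached."""

    open_source: bool
    install_is_public: bool   # e.g., an npm package on the public registry
    endpoint_is_public: bool  # e.g., a remote server on the public internet


def can_publish(server: Server) -> bool:
    # Either form of public availability is enough; open_source is ignored.
    return server.install_is_public or server.endpoint_is_public


closed_remote = Server(open_source=False, install_is_public=False, endpoint_is_public=True)
internal_only = Server(open_source=True, install_is_public=False, endpoint_is_public=False)

print(can_publish(closed_remote))  # prints True
print(can_publish(internal_only))  # prints False
```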

### Relationship with Downstream Aggregators

The MCP Registry is intended to be consumed primarily by downstream aggregators, such as MCP server marketplaces.

The metadata hosted by the MCP Registry is deliberately unopinionated. Downstream aggregators can provide curation or additional metadata such as community ratings.

We expect that downstream aggregators will use the MCP Registry API to pull new metadata on a regular but infrequent basis (for example, once per hour). See the [MCP Registry Aggregators guide](./registry-aggregators) for more information.
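
One plausible shape for such a pull is sketched below. It assumes the API supports cursor-based pagination and a "changed since" filter, both hidden behind a hypothetical `fetch_page` callback. The `sync` function, the `rating` field, and the sample entries are also illustrative.

```python
from typing import Callable, Optional

# Assumed shape: fetch_page(since, cursor) -> (entries, next cursor or None).
Page = tuple[list[dict], Optional[str]]
FetchPage = Callable[[Optional[str], Optional[str]], Page]


def sync(fetch_page: FetchPage, catalog: dict, since: Optional[str]) -> int:
    """Copy upstream entries into catalog and return how many were written."""
    written = 0
    cursor = None
    while True:
        entries, cursor = fetch_page(since, cursor)
        for entry in entries:
            key = (entry["name"], entry["version"])
            # New servers start unrated; existing ratings are left untouched.
            record = catalog.setdefault(key, {"rating": None})
            record["upstream"] = entry
            written += 1
        if cursor is None:
            return written


# Stand-in for the HTTP API: two hypothetical pages keyed by cursor.
PAGES = {
    None: ([{"name": "com.example/weather", "version": "1.2.0"}], "page-2"),
    "page-2": ([{"name": "io.github.user/notes", "version": "0.1.0"}], None),
}

catalog = {("com.example/weather", "1.2.0"): {"rating": 4.5}}
written = sync(lambda since, cursor: PAGES[cursor], catalog, since=None)
print(written)  # prints 2
```

Keeping upstream metadata under its own key lets the aggregator refresh it on a schedule (for example, from an hourly job) without overwriting its own curation data.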

### Relationship with Other MCP Registries

In addition to a public REST API, the MCP Registry defines an [OpenAPI spec](https://github.com/modelcontextprotocol/registry/blob/main/docs/reference/api/openapi.yaml) that other MCP registries can implement to give MCP host applications a standardized interface.

We expect that many downstream aggregators will implement this interface. Private MCP registries can implement it as well to benefit from existing host application support.

The official MCP Registry codebase is **not** designed for self-hosting, and the registry maintainers cannot provide support for this use case. If you fork it, you will need to maintain and operate it independently.

### Relationship with MCP Host Applications

The MCP Registry is not intended to be directly consumed by host applications. Instead, host applications should consume other MCP registries, such as downstream marketplaces, via a REST API conforming to the official MCP Registry's OpenAPI spec.

## Trust and Security

### Verifying Server Authenticity

The MCP Registry uses namespace authentication to ensure that servers come from their claimed sources. Server names follow a reverse DNS format (like `io.github.username/server` or `com.example/server`) that ties them to verified GitHub accounts or domains.

Only the legitimate owner of a GitHub account or domain can publish servers under the corresponding namespace, so each published server can be traced to an accountable publisher. For details on authentication methods, see the [Authentication guide](./authentication).
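
A simplified model of the namespace check might look like the following. The function names are hypothetical, and the sketch assumes ownership has already been verified. It follows the name formats `io.github.username/*` (or `io.github.orgname/*`) and `com.example.*/*`.

```python
def github_namespace(username: str) -> str:
    """Hypothetical helper: namespace for a verified GitHub user or organization."""
    return f"io.github.{username}"


def domain_namespace(domain: str) -> str:
    """Hypothetical helper: reverse the labels of a verified domain."""
    return ".".join(reversed(domain.split(".")))


def may_publish(server_name: str, verified: set[str]) -> bool:
    # The part before the first "/" is the namespace.
    namespace, _, server = server_name.partition("/")
    if not server:
        return False
    if namespace in verified:
        return True
    # Domain-based names have the form com.example.*/*.
    return any(
        namespace.startswith(ns + ".")
        for ns in verified
        if not ns.startswith("io.github.")
    )


verified = {github_namespace("username"), domain_namespace("example.com")}
print(may_publish("com.example/server", verified))      # prints True
print(may_publish("io.github.other/server", verified))  # prints False
```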

### Security Scanning

The MCP Registry delegates security scanning to:

* **Underlying package registries**: npm, PyPI, Docker Hub, and other package registries perform their own security scanning and vulnerability detection.
* **Downstream aggregators**: MCP Registry aggregators and marketplaces can implement additional security checks, ratings, or curation.

The MCP Registry itself focuses on namespace authentication and metadata hosting, and relies on the broader ecosystem to scan server code.

### Spam Prevention

The MCP Registry uses multiple mechanisms to prevent spam:

* **Namespace authentication requirements**: Publishers must verify ownership of their namespace through GitHub, DNS, or HTTP challenges, which prevents arbitrary spam submissions.
* **Character limits and validation**: Free-form fields have strict character limits and regex validation to prevent abuse.
* **Manual takedown**: The registry maintainers can manually remove spam or malicious servers. See the [Moderation Policy](./moderation-policy) for details on what content is removed.
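
The character limits and regex validation can be illustrated with a small check. The pattern, the 100-character limit, and the `validate` function are assumptions chosen for the example, not the registry's confirmed rules.

```python
import re

# Assumed values for illustration only.
NAME_PATTERN = re.compile(r"[A-Za-z0-9.-]+/[A-Za-z0-9._-]+")
MAX_DESCRIPTION_LENGTH = 100


def validate(entry: dict) -> list[str]:
    """Hypothetical validator: return a list of problems (empty if valid)."""
    errors = []
    # fullmatch rejects names with extra text before or after the pattern.
    if not NAME_PATTERN.fullmatch(entry.get("name", "")):
        errors.append("invalid name")
    if len(entry.get("description", "")) > MAX_DESCRIPTION_LENGTH:
        errors.append("description too long")
    return errors


print(validate({"name": "com.example/server", "description": "Weather data"}))  # prints []
print(validate({"name": "buy now!", "description": "x" * 500}))
```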

Future spam prevention measures under consideration include stricter rate limiting, AI-based spam detection, and community reporting capabilities.