# How to Authenticate When Publishing to the Official MCP Registry
Source: https://modelcontextprotocol.io/registry/authentication

> [!NOTE]
>
> The MCP Registry is currently in preview. Breaking changes or data resets may occur before general availability. If you encounter any issues, please report them on [GitHub](https://github.com/modelcontextprotocol/registry/issues).

You must authenticate before publishing to the official MCP Registry. The registry supports GitHub-based and domain-based (DNS or HTTP) authentication, and the method you choose determines the namespace of your server's name.

If you choose GitHub-based authentication, your server's name in `server.json` **MUST** be of the form `io.github.username/*` (or `io.github.orgname/*`). For example, `io.github.alice/weather-server`.

If you choose domain-based authentication, your server's name in `server.json` **MUST** be of the form `com.example.*/*`, where `com.example` is the reverse-DNS form of your domain name. For example, `io.modelcontextprotocol/everything` uses the reverse-DNS form of `modelcontextprotocol.io`.

| Authentication | Name Format | Example Name |
| - | - | - |
| GitHub-based | `io.github.username/*` or `io.github.orgname/*` | `io.github.alice/weather-server` |
| Domain-based | `com.example.*/*` | `io.modelcontextprotocol/everything` |
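
A minimal sketch of the domain-based naming rule, useful for checking a name before you publish. The helpers `reverse_dns` and `name_matches_domain` are hypothetical, and accepting both the bare form (as in the table's example) and the subdomain form is an assumption drawn from the table, not the registry's own validation logic.

```bash
# Hypothetical helper: reverse a domain's labels (example.com -> com.example).
reverse_dns() {
  printf '%s\n' "$1" | awk -F. '{ for (i = NF; i > 1; i--) printf "%s.", $i; print $1 }'
}

# Hypothetical helper: succeed if server name $1 falls under domain $2.
# Assumption: both "com.example/name" and "com.example.sub/name" are in scope.
name_matches_domain() {
  prefix="$(reverse_dns "$2")"
  case "$1" in
    "$prefix"/?* | "$prefix".?*/?*) return 0 ;;
    *) return 1 ;;
  esac
}

reverse_dns modelcontextprotocol.io  # prints "io.modelcontextprotocol"
```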

## GitHub Authentication

GitHub authentication uses an OAuth flow initiated by the `mcp-publisher` CLI tool.

To perform GitHub authentication, navigate to your server project directory and run:

```bash
mcp-publisher login github
```

You should see output like:

```text Output
Logging in with github...

To authenticate, please:
1. Go to: https://github.com/login/device
2. Enter code: ABCD-1234
3. Authorize this application
Waiting for authorization...
```

Open the link, enter the code printed in your terminal (`ABCD-1234` in the output above), and authorize the application. Then return to the terminal, where you should see output like:

```text Output
Successfully authenticated!
✓ Successfully logged in
```

### Personal vs. organization namespaces

GitHub authentication always grants your personal namespace, `io.github.<your-username>/*`.

To publish under an **organization** namespace (`io.github.<orgname>/*`), you must be an **Owner** of that organization. Ordinary org membership is no longer sufficient: the registry checks your membership role and grants the org namespace only to Owners (the `admin` role in GitHub's API). This prevents someone who merely belongs to an org from publishing or overwriting servers under the org's name.
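
The rule can be sketched as a small filter that predicts which namespaces you should receive. The `granted_namespaces` helper, its `org role` input format, and the names `acme` and `globex` are hypothetical; this mirrors the behavior described above rather than the registry's actual code.

```bash
# Hypothetical helper: print the namespaces user $1 should be granted.
# Reads one "org role" pair per line on stdin (assumed input format).
granted_namespaces() {
  echo "io.github.$1/*"            # the personal namespace is always granted
  while read -r org role; do
    if [ "$role" = "admin" ]; then # only Owners get the org namespace
      echo "io.github.${org}/*"
    fi
  done
}

# "acme" and "globex" are made-up organizations.
printf 'acme admin\nglobex member\n' | granted_namespaces alice
# io.github.alice/*
# io.github.acme/*
```

If you have the GitHub CLI installed, something like `gh api user/memberships/orgs --jq '.[] | "\(.organization.login) \(.role)"'` should produce real input in that format.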

> [!WARNING]
>
> **`mcp-publisher login github` cannot currently publish to an organization namespace.**
>
> The interactive device flow authenticates against a GitHub App, and GitHub App user tokens cannot read organization memberships. GitHub returns an empty list, so the registry sees no organizations you own and grants only your personal namespace. This affects everyone, regardless of your role in the organization or whether your membership is public. Tracking issue: [#1468](https://github.com/modelcontextprotocol/registry/issues/1468).
>
> To publish an organization server today, use one of the two paths that can prove your organization role:
>
> * **[GitHub Actions](./github-actions)**: publishes via OIDC, which is unaffected.
> * **A Personal Access Token**: run `mcp-publisher login github --token <YOUR_TOKEN>` with a token that meets the requirements below.

If you authenticate with a Personal Access Token (PAT), whether in CI or to work around the limitation above, the token must let the registry read your organization role. A token without that access can still publish to your personal namespace, but the org namespace is silently withheld. The exact requirement depends on the token type:

* **Classic PAT**: grant the `read:org` scope.
* **Fine-grained PAT**: grant the **Organization permissions → Members → Read-only** permission (the fine-grained equivalent of `read:org`). Without it, GitHub returns no organization membership for the token and you'll get your personal namespace only. Note that a fine-grained PAT is bound to a single resource owner, so it can only see the organization it was created for.

Either way, the token needs **no** repository scopes, because the registry never reads or writes your code.
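
Because a missing scope fails silently, it can help to check a classic PAT before logging in. This sketch relies on the `X-OAuth-Scopes` response header that GitHub returns for classic tokens; `can_read_org` and `login_with_pat` are hypothetical helpers, and the check does not apply to fine-grained PATs.

```bash
# Hypothetical helper: read HTTP response headers on stdin and succeed if the
# token has read:org (write:org and admin:org include it).
can_read_org() {
  tr -d '\r' | grep -i '^x-oauth-scopes:' | grep -Eq '[ :](read|write|admin):org(,|$)'
}

# Hypothetical helper: log in with classic PAT $1 only if it can read org roles.
login_with_pat() {
  if curl -sS -I -H "Authorization: Bearer $1" https://api.github.com/user | can_read_org; then
    mcp-publisher login github --token "$1"
  else
    echo "Token lacks read:org; only the personal namespace would be granted" >&2
    return 1
  fi
}
```

In CI, pass the token from a secret, for example `login_with_pat "${MCP_GITHUB_TOKEN}"` (the variable name is hypothetical).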

## DNS Authentication

DNS authentication is a domain-based authentication method that relies on a DNS TXT record.

> [!WARNING]
>
> The TXT record must be placed on the **apex** of your domain (e.g. `example.com`), **not** under a selector like `_mcp-auth.example.com` or `_mcp-registry.example.com`. MCP DNS auth follows SPF-style placement (apex), not DKIM-style (selector). If you put the record under a selector, the registry will not see it and authentication will fail with a generic signature error.
>
> If you rotate keys, also remember to remove the previous TXT record from the apex — a stale record left behind will be tried first and cause verification to fail.

To perform DNS authentication using the `mcp-publisher` CLI tool, first generate a TXT record from a public/private key pair. In your server project directory, run the one block below that matches your key type (Ed25519, ECDSA P-384, Google KMS, or Azure Key Vault).

> [!NOTE]
>
> The Ed25519 codepath requires **OpenSSL 3.0 or later**. macOS ships with LibreSSL by default (the system `openssl` binary), which does not implement Ed25519 in `genpkey` and fails with `Algorithm Ed25519 not found`. On macOS, install OpenSSL 3 (`brew install openssl@3`) and invoke it explicitly — for example, replace `openssl` with `/opt/homebrew/opt/openssl@3/bin/openssl` (Apple Silicon) or `/usr/local/opt/openssl@3/bin/openssl` (Intel) in the commands below. The ECDSA P-384 codepath works on LibreSSL.
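
A small sketch for locating a suitable binary automatically, using the paths from the note. The helpers `is_openssl3` and `pick_openssl` and the `OPENSSL` variable are hypothetical. The check matches on the product name as well as the version, because LibreSSL also has 3.x version numbers.

```bash
# Hypothetical helper: succeed if "$1" is an OpenSSL (not LibreSSL) 3+ version string.
is_openssl3() {
  case "$1" in
    "OpenSSL "[3-9].*) return 0 ;;
    *) return 1 ;;
  esac
}

# Hypothetical helper: print the path of the first candidate that is OpenSSL 3+.
pick_openssl() {
  for bin in openssl \
      /opt/homebrew/opt/openssl@3/bin/openssl \
      /usr/local/opt/openssl@3/bin/openssl; do
    if version="$("$bin" version 2>/dev/null)" && is_openssl3 "$version"; then
      command -v "$bin"
      return 0
    fi
  done
  echo "No OpenSSL 3 binary found" >&2
  return 1
}

OPENSSL="$(pick_openssl)" && echo "Using ${OPENSSL}"
```

You can then substitute `"${OPENSSL}"` for `openssl` in the Ed25519 commands.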

```bash Ed25519
MY_DOMAIN="example.com"

# Generate public/private key pair using Ed25519
openssl genpkey -algorithm Ed25519 -out key.pem

# Generate TXT record
PUBLIC_KEY="$(openssl pkey -in key.pem -pubout -outform DER | tail -c 32 | base64)"
echo "${MY_DOMAIN}. IN TXT \"v=MCPv1; k=ed25519; p=${PUBLIC_KEY}\""
```

```bash ECDSA P-384
MY_DOMAIN="example.com"

# Generate public/private key pair using ECDSA P-384
openssl genpkey -algorithm EC -pkeyopt ec_paramgen_curve:secp384r1 -out key.pem

# Generate TXT record
PUBLIC_KEY="$(openssl ec -in key.pem -text -noout -conv_form compressed | grep -A4 "pub:" | tail -n +2 | tr -d ' :\n' | xxd -r -p | base64)"
echo "${MY_DOMAIN}. IN TXT \"v=MCPv1; k=ecdsap384; p=${PUBLIC_KEY}\""
```

```bash Google KMS
MY_DOMAIN="example.com"
MY_PROJECT="myproject"
MY_KEYRING="mykeyring"
MY_KEY_NAME="mykey"

# Log in using gcloud CLI (https://cloud.google.com/sdk/docs/install)
gcloud auth login

# Set default project
gcloud config set project "${MY_PROJECT}"

# Create a keyring in your project
gcloud kms keyrings create "${MY_KEYRING}" --location global

# Create an Ed25519 signing key
gcloud kms keys create "${MY_KEY_NAME}" --default-algorithm=ec-sign-ed25519 --purpose=asymmetric-signing --keyring="${MY_KEYRING}" --location=global

# Enable Application Default Credentials (ADC) so the publisher tool can sign
gcloud auth application-default login

# Attempt login to show the public key
mcp-publisher login dns google-kms --domain="${MY_DOMAIN}" --resource="projects/${MY_PROJECT}/locations/global/keyRings/${MY_KEYRING}/cryptoKeys/${MY_KEY_NAME}/cryptoKeyVersions/1"

# Copy the "Expected proof record":
# ${MY_DOMAIN}. IN TXT "v=MCPv1; k=ed25519; p=${PUBLIC_KEY}"
```

```bash Azure Key Vault
MY_DOMAIN="example.com"
MY_SUBSCRIPTION="subscription name or ID"
MY_RESOURCE_GROUP="MyResourceGroup"
MY_KEY_VAULT="MyKeyVault"
MY_KEY_NAME="MyKey"

# Log in using Azure CLI (https://learn.microsoft.com/en-us/cli/azure/install-azure-cli)
az login

# Set default subscription
az account set --subscription "${MY_SUBSCRIPTION}"

# Create a resource group
az group create --location westus --resource-group "${MY_RESOURCE_GROUP}"

# Create a key vault
az keyvault create --name "${MY_KEY_VAULT}" --location westus --resource-group "${MY_RESOURCE_GROUP}"

# Create an ECDSA P-384 signing key
az keyvault key create --name "${MY_KEY_NAME}" --vault-name "${MY_KEY_VAULT}" --curve P-384

# Attempt login to show the public key
mcp-publisher login dns azure-key-vault --domain="${MY_DOMAIN}" --vault "${MY_KEY_VAULT}" --key "${MY_KEY_NAME}"

# Copy the "Expected proof record":
# ${MY_DOMAIN}. IN TXT "v=MCPv1; k=ecdsap384; p=${PUBLIC_KEY}"
```
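
If an `openssl` step fails, the pipelines above still print a record, just with an empty or truncated `p=` value. This sketch catches that by checking the decoded key length: 32 bytes for Ed25519, and 49 bytes for a compressed P-384 point (one prefix byte plus a 48-byte coordinate). The `check_record` helper is hypothetical, and the lengths are inferred from the OpenSSL commands above.

```bash
# Hypothetical helper: check that the p= value in record $1 has the length
# expected for its k= algorithm (lengths inferred from the commands above).
check_record() {
  alg="$(printf '%s\n' "$1" | sed -n 's|.*; k=\([a-z0-9]*\);.*|\1|p')"
  key="$(printf '%s\n' "$1" | sed -n 's|.*; p=\([A-Za-z0-9+/=]*\).*|\1|p')"
  bytes="$(printf '%s\n' "$key" | base64 -d | wc -c | tr -d ' ')"
  case "${alg}:${bytes}" in
    ed25519:32 | ecdsap384:49) echo "ok: ${alg}, ${bytes} bytes" ;;
    *) echo "unexpected: k=${alg}, ${bytes} bytes" >&2; return 1 ;;
  esac
}

check_record "v=MCPv1; k=ed25519; p=CmELkdW27Q+pySZRD1ezkXAG/SbeDhGWAjtuKKMKixg="
# ok: ed25519, 32 bytes
```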

Then add the TXT record in your DNS provider's control panel. Propagation may take several minutes. Once the record has propagated, log in with the `mcp-publisher login` command for the same key type:

```bash Ed25519
MY_DOMAIN="example.com"

PRIVATE_KEY="$(openssl pkey -in key.pem -noout -text | grep -A3 "priv:" | tail -n +2 | tr -d ' :\n')"
mcp-publisher login dns --domain "${MY_DOMAIN}" --private-key "${PRIVATE_KEY}"
```

```bash ECDSA P-384
MY_DOMAIN="example.com"

PRIVATE_KEY="$(openssl ec -in key.pem -noout -text | grep -A4 "priv:" | tail -n +2 | tr -d ' :\n')"
mcp-publisher login dns --algorithm ecdsap384 --domain "${MY_DOMAIN}" --private-key "${PRIVATE_KEY}"
```

```bash Google KMS
MY_DOMAIN="example.com"
MY_PROJECT="myproject"
MY_KEYRING="mykeyring"
MY_KEY_NAME="mykey"

mcp-publisher login dns google-kms --domain="${MY_DOMAIN}" --resource="projects/${MY_PROJECT}/locations/global/keyRings/${MY_KEYRING}/cryptoKeys/${MY_KEY_NAME}/cryptoKeyVersions/1"
```

```bash Azure Key Vault
MY_DOMAIN="example.com"
MY_KEY_VAULT="MyKeyVault"
MY_KEY_NAME="MyKey"

mcp-publisher login dns azure-key-vault --domain="${MY_DOMAIN}" --vault "${MY_KEY_VAULT}" --key "${MY_KEY_NAME}"
```
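
To script the wait for propagation, you can poll DNS before logging in. This is a sketch: `wait_for_record` is a hypothetical helper, the 20 attempts and 30-second interval are arbitrary, and your resolver's view may differ from the registry's.

```bash
# Hypothetical helper: poll until domain $1 serves TXT value $2.
# $3 is the number of attempts (default 20, an arbitrary choice).
wait_for_record() {
  domain="$1"
  record="$2"
  tries="${3:-20}"
  while [ "$tries" -gt 0 ]; do
    # dig +short prints each TXT value wrapped in double quotes.
    if dig TXT "$domain" +short | grep -qF "\"${record}\""; then
      return 0
    fi
    tries=$((tries - 1))
    if [ "$tries" -gt 0 ]; then sleep 30; fi
  done
  echo "Record not visible at ${domain} yet" >&2
  return 1
}
```

Chain it in front of the login command with `&&`, for example `wait_for_record "${MY_DOMAIN}" "v=MCPv1; k=ed25519; p=${PUBLIC_KEY}" && mcp-publisher login dns --domain "${MY_DOMAIN}" --private-key "${PRIVATE_KEY}"`.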

## HTTP Authentication

HTTP authentication is a domain-based authentication method that relies on a `/.well-known/mcp-registry-auth` file hosted on your domain, such as `https://example.com/.well-known/mcp-registry-auth`.

To perform HTTP authentication using the `mcp-publisher` CLI tool, first generate an `mcp-registry-auth` file from a public/private key pair. In your server project directory, run the one block below that matches your key type (Ed25519, ECDSA P-384, Google KMS, or Azure Key Vault).

> [!NOTE]
>
> As with DNS authentication, the Ed25519 codepath requires **OpenSSL 3.0 or later**. macOS's system LibreSSL does not support Ed25519 in `genpkey`. See the note in the [DNS Authentication](#dns-authentication) section for the macOS workaround.

```bash Ed25519
# Generate public/private key pair using Ed25519
openssl genpkey -algorithm Ed25519 -out key.pem

# Generate mcp-registry-auth file
PUBLIC_KEY="$(openssl pkey -in key.pem -pubout -outform DER | tail -c 32 | base64)"
echo "v=MCPv1; k=ed25519; p=${PUBLIC_KEY}" > mcp-registry-auth
```

```bash ECDSA P-384
# Generate public/private key pair using ECDSA P-384
openssl genpkey -algorithm EC -pkeyopt ec_paramgen_curve:secp384r1 -out key.pem

# Generate mcp-registry-auth file
PUBLIC_KEY="$(openssl ec -in key.pem -text -noout -conv_form compressed | grep -A4 "pub:" | tail -n +2 | tr -d ' :\n' | xxd -r -p | base64)"
echo "v=MCPv1; k=ecdsap384; p=${PUBLIC_KEY}" > mcp-registry-auth
```

```bash Google KMS
MY_DOMAIN="example.com"
MY_PROJECT="myproject"
MY_KEYRING="mykeyring"
MY_KEY_NAME="mykey"

# Log in using gcloud CLI (https://cloud.google.com/sdk/docs/install)
gcloud auth login

# Set default project
gcloud config set project "${MY_PROJECT}"

# Create a keyring in your project
gcloud kms keyrings create "${MY_KEYRING}" --location global

# Create an Ed25519 signing key
gcloud kms keys create "${MY_KEY_NAME}" --default-algorithm=ec-sign-ed25519 --purpose=asymmetric-signing --keyring="${MY_KEYRING}" --location=global

# Enable Application Default Credentials (ADC) so the publisher tool can sign
gcloud auth application-default login

# Attempt login to show the public key
mcp-publisher login http google-kms --domain="${MY_DOMAIN}" --resource="projects/${MY_PROJECT}/locations/global/keyRings/${MY_KEYRING}/cryptoKeys/${MY_KEY_NAME}/cryptoKeyVersions/1"

# Copy the "Expected proof record" to `./mcp-registry-auth`:
# v=MCPv1; k=ed25519; p=${PUBLIC_KEY}
```

```bash Azure Key Vault
MY_DOMAIN="example.com"
MY_SUBSCRIPTION="subscription name or ID"
MY_RESOURCE_GROUP="MyResourceGroup"
MY_KEY_VAULT="MyKeyVault"
MY_KEY_NAME="MyKey"

# Log in using Azure CLI (https://learn.microsoft.com/en-us/cli/azure/install-azure-cli)
az login

# Set default subscription
az account set --subscription "${MY_SUBSCRIPTION}"

# Create a resource group
az group create --location westus --resource-group "${MY_RESOURCE_GROUP}"

# Create a key vault
az keyvault create --name "${MY_KEY_VAULT}" --location westus --resource-group "${MY_RESOURCE_GROUP}"

# Create an ECDSA P-384 signing key
az keyvault key create --name "${MY_KEY_NAME}" --vault-name "${MY_KEY_VAULT}" --curve P-384

# Attempt login to show the public key
mcp-publisher login http azure-key-vault --domain="${MY_DOMAIN}" --vault "${MY_KEY_VAULT}" --key "${MY_KEY_NAME}"

# Copy the "Expected proof record" to `./mcp-registry-auth`:
# v=MCPv1; k=ecdsap384; p=${PUBLIC_KEY}
```
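
The Google KMS and Azure Key Vault flows end with a manual copy step, which could be scripted to avoid transcription errors. This sketch reads the `v=MCPv1; k=...; p=...` string that follows the `Expected proof record:` line in the login output; `extract_proof_record` and `save_proof_record` are hypothetical helpers.

```bash
# Hypothetical helper: print the proof record that follows the
# "Expected proof record:" line on stdin.
extract_proof_record() {
  grep -A1 'Expected proof record:' | grep -Eo 'v=MCPv1; k=[a-z0-9]+; p=[A-Za-z0-9+/=]+' | head -n 1
}

# Hypothetical helper: run the given command, write the record it prints to
# ./mcp-registry-auth, and fail if no record was found.
save_proof_record() {
  "$@" 2>&1 | extract_proof_record > mcp-registry-auth
  [ -s mcp-registry-auth ]
}
```

For example: `save_proof_record mcp-publisher login http azure-key-vault --domain="${MY_DOMAIN}" --vault "${MY_KEY_VAULT}" --key "${MY_KEY_NAME}"`.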

Then host the `mcp-registry-auth` file at `/.well-known/mcp-registry-auth` on your domain. Once the file is being served, log in with the `mcp-publisher login` command for the same key type:

```bash Ed25519
MY_DOMAIN="example.com"
PRIVATE_KEY="$(openssl pkey -in key.pem -noout -text | grep -A3 "priv:" | tail -n +2 | tr -d ' :\n')"
mcp-publisher login http --domain "${MY_DOMAIN}" --private-key "${PRIVATE_KEY}"
```

```bash ECDSA P-384
MY_DOMAIN="example.com"
PRIVATE_KEY="$(openssl ec -in key.pem -noout -text | grep -A4 "priv:" | tail -n +2 | tr -d ' :\n')"
mcp-publisher login http --algorithm ecdsap384 --domain "${MY_DOMAIN}" --private-key "${PRIVATE_KEY}"
```

```bash Google KMS
MY_DOMAIN="example.com"
MY_PROJECT="myproject"
MY_KEYRING="mykeyring"
MY_KEY_NAME="mykey"

mcp-publisher login http google-kms --domain="${MY_DOMAIN}" --resource="projects/${MY_PROJECT}/locations/global/keyRings/${MY_KEYRING}/cryptoKeys/${MY_KEY_NAME}/cryptoKeyVersions/1"
```

```bash Azure Key Vault
MY_DOMAIN="example.com"
MY_KEY_VAULT="MyKeyVault"
MY_KEY_NAME="MyKey"

mcp-publisher login http azure-key-vault --domain="${MY_DOMAIN}" --vault "${MY_KEY_VAULT}" --key "${MY_KEY_NAME}"
```
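
How you perform the hosting step depends on your web server. A minimal sketch, assuming a static site served from a local web root directory; the `stage_proof` helper and the `./public` path are hypothetical.

```bash
# Hypothetical helper: copy proof file $1 into the .well-known directory of web root $2.
stage_proof() {
  src="$1"
  webroot="$2"
  # Refuse anything that is not a proof record (e.g. key.pem passed by mistake).
  if ! grep -q '^v=MCPv1; ' "$src"; then
    echo "${src} does not look like a proof record" >&2
    return 1
  fi
  mkdir -p "${webroot}/.well-known" &&
    cp "$src" "${webroot}/.well-known/mcp-registry-auth"
}
```

Run `stage_proof mcp-registry-auth ./public` before deploying. Some static site generators skip dot-prefixed directories, so confirm that `.well-known` appears in the deployed output.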

### Troubleshooting failed HTTP verification

The Registry fetches your verification file from its own infrastructure when you run `mcp-publisher login http`, so a `curl` that succeeds on your machine does not prove that login will work. The Registry itself must be able to reach the endpoint.

> [!WARNING]
>
> If the Registry cannot use the endpoint, login fails with `token exchange failed with status 401` even though the file is served correctly to every other client.

The fetch is a plain HTTPS request with these properties:

| Property | Requirement |
| - | - |
| Request | `GET https://<domain>/.well-known/mcp-registry-auth`, sent with `Accept: text/plain` and `User-Agent: mcp-registry/1.0` |
| Status | `200 OK`. Redirects are not followed, so a `3xx` fails verification |
| Body | The proof record, at most 4096 bytes. Surrounding whitespace is ignored |
| Timeout | 10 seconds for the whole request |
| Origin | The hosted Registry runs on Google Cloud, so the request arrives from Google Cloud addresses rather than from a single fixed address you can allowlist |

Because the request originates from cloud infrastructure rather than a browser on a residential network, failures usually come from edge rules that block it or from hosting misconfigurations that a browser hides:

* a WAF, bot-management, or "under attack" rule that challenges or blocks non-browser clients
* a geo-block or IP allowlist that excludes Google Cloud address ranges
* an `AAAA` (IPv6) record pointing at an address that is not reachable. Verification fails if none of the domain's public addresses can be reached, even when IPv4 works in a browser
* a `301`/`302` redirect to another host or path, which the Registry does not follow
* `/.well-known/mcp-registry-auth` answering `200 OK` with an HTML error page instead of the proof record

To see what the Registry sees, request the file the same way it does, ideally from a network other than your own:

```bash theme={null}
curl -sS -o - -w '\n%{http_code}\n' \
  -H 'Accept: text/plain' \
  -A 'mcp-registry/1.0' \
  https://example.com/.well-known/mcp-registry-auth
```

The response body must be the proof record printed by the login command (`v=MCPv1; k=...; p=...`). When the Registry cannot use the endpoint, the login error carries the Registry's own fetch failure, such as `dial tcp <ip>:443: i/o timeout`, `HTTP 403: failed to fetch key from ...`, or `HTTP 301: failed to fetch key from ...`. Allow plain HTTPS clients through for `/.well-known/mcp-registry-auth`, serve the path without redirects, then retry.
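
The requirements in the table can be combined into a preflight check that tests IPv4 and IPv6 separately, which helps expose an unreachable `AAAA` record. This is a sketch with hypothetical helpers (`check_response`, `preflight`), not the Registry's own verification code.

```bash
# Hypothetical helper: check HTTP status $1 and body file $2 against the table.
check_response() {
  if [ "$1" != "200" ]; then
    echo "FAIL: HTTP $1"; return 1
  fi
  if [ "$(wc -c < "$2" | tr -d ' ')" -gt 4096 ]; then
    echo "FAIL: body over 4096 bytes"; return 1
  fi
  if ! grep -q '^[[:space:]]*v=MCPv1;' "$2"; then
    echo "FAIL: body is not a proof record"; return 1
  fi
  echo "OK"
}

# Hypothetical helper: fetch the file for domain $1 over IPv4, then IPv6.
preflight() {
  body="$(mktemp)"
  for family in -4 -6; do
    : > "$body"  # clear any previous response
    # curl reports status 000 when the connection fails or times out.
    code="$(curl "$family" -sS --max-time 10 -o "$body" -w '%{http_code}' \
      -H 'Accept: text/plain' -A 'mcp-registry/1.0' \
      "https://$1/.well-known/mcp-registry-auth")" || true
    printf '%s: ' "$family"
    check_response "$code" "$body" || true
  done
  rm -f "$body"
}
```

Run `preflight example.com`. A `-6` failure is only meaningful if the domain has an `AAAA` record and your own network has IPv6 connectivity.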

Addresses that resolve to loopback, private, link-local, or carrier-grade NAT ranges are refused by design, so the endpoint must be reachable at a public address.
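
A rough way to spot such addresses in your `A` records, assuming the standard IPv4 ranges for each category. The helpers `is_refused_ipv4` and `list_refused` are hypothetical, IPv6 is not covered, and the Registry's exact list may be broader.

```bash
# Hypothetical helper: succeed if IPv4 address $1 is in one of the named ranges.
is_refused_ipv4() {
  first="${1%%.*}"
  rest="${1#*.}"
  second="${rest%%.*}"
  case "$first" in
    127 | 10) return 0 ;;                                   # loopback, private 10/8
    172) [ "$second" -ge 16 ] && [ "$second" -le 31 ] ;;    # private 172.16/12
    192) [ "$second" -eq 168 ] ;;                           # private 192.168/16
    169) [ "$second" -eq 254 ] ;;                           # link-local 169.254/16
    100) [ "$second" -ge 64 ] && [ "$second" -le 127 ] ;;   # carrier-grade NAT 100.64/10
    *) return 1 ;;
  esac
}

# Hypothetical helper: print each A record of domain $1 that falls in those ranges.
list_refused() {
  dig A "$1" +short | grep -E '^[0-9]+(\.[0-9]+){3}$' | while read -r ip; do
    if is_refused_ipv4 "$ip"; then echo "$ip"; fi
  done
}
```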

## Troubleshooting DNS and HTTP authentication

If `mcp-publisher login dns` or `mcp-publisher login http` fails, check the published proof record before changing keys or retrying. A fetch failure and a signature mismatch have different causes, so read the detailed error returned by the Registry to see which one you hit.

### Compare the "Expected proof record" against what is actually published

Each login invocation prints an `Expected proof record:` line, for example:

```text Output
Expected proof record:
v=MCPv1; k=ed25519; p=CmELkdW27Q+pySZRD1ezkXAG/SbeDhGWAjtuKKMKixg=
```

Check that the algorithm (`k=`) and public key (`p=`) in the published MCPv1 record match the current login command's output. Rerun the login command after rotating a key so you compare against the freshly derived public key. For HTTP verification, surrounding whitespace and trailing newlines are trimmed; their presence alone does not cause a signature mismatch. Avoid editing or wrapping the public-key data itself.

When a signature does not match, the Registry's error includes fingerprints of the published keys it tried. Compare these with the key you intended to publish to help identify a stale record or a mismatch between the private key and published public key.
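
Base64 keys are hard to compare by eye, so a field-by-field comparison can help. This sketch uses hypothetical helpers (`record_field`, `compare_records`) and assumes one record per argument; it ignores surrounding spaces and the quotes that `dig` adds.

```bash
# Hypothetical helper: print field $1 (e.g. k or p) from proof record $2.
record_field() {
  printf '%s\n' "$2" | tr ';' '\n' | sed -n "s/^[[:space:]]*$1=//p" | tr -d '" \r'
}

# Hypothetical helper: report which of k= and p= differ between the
# expected record ($1) and the published record ($2).
compare_records() {
  result=0
  for name in k p; do
    if [ "$(record_field "$name" "$1")" != "$(record_field "$name" "$2")" ]; then
      echo "mismatch in ${name}="
      result=1
    fi
  done
  return "$result"
}

expected="v=MCPv1; k=ed25519; p=CmELkdW27Q+pySZRD1ezkXAG/SbeDhGWAjtuKKMKixg="
compare_records "$expected" "\"${expected}\"" && echo "match"  # prints "match"
```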

### DNS: verify the TXT record before logging in

Confirm an MCPv1 TXT record is published at the exact domain passed to `--domain`, rather than at a selector such as `_mcp-auth.<domain>`:

```bash
dig TXT example.com +short
# Expect a record like:
# "v=MCPv1; k=ed25519; p=CmELkdW27Q+pySZRD1ezkXAG/SbeDhGWAjtuKKMKixg="
```

If no MCPv1 record appears, check the DNS provider's record name and value, then allow for DNS propagation and cached responses after correcting it. If `dig TXT _mcp-auth.example.com +short` returns the proof record but `dig TXT example.com +short` does not, it is published at the wrong name (see the apex warning above).

When the Registry finds a well-formed MCPv1 record at a known wrong selector (`_mcp-auth.<domain>` or `_mcp-registry.<domain>`) but none at the requested domain, it returns a specific error identifying the misplaced record.

The Registry tries all valid published MCP keys; a different key in another TXT record does not take precedence over the correct one. Ensure at least one record contains the public key for the private key used by the login command. Remove retired MCP authentication records when they are no longer needed, while preserving keys still in use and TXT records for other services.
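
These DNS checks can be sketched as one function that distinguishes a correct, misplaced, or missing record. The `diagnose_dns` helper and its messages are hypothetical; it only checks the two selectors named above, using your local resolver.

```bash
# Hypothetical helper: locate public key $2 among the TXT records of domain $1.
diagnose_dns() {
  domain="$1"
  key="$2"
  # Any one MCPv1 record containing the key is enough; other records are ignored.
  if dig TXT "$domain" +short | grep -F 'v=MCPv1;' | grep -qF "p=${key}"; then
    echo "ok: key published at ${domain}"
    return 0
  fi
  for selector in _mcp-auth _mcp-registry; do
    if dig TXT "${selector}.${domain}" +short | grep -qF "p=${key}"; then
      echo "misplaced: move the record from ${selector}.${domain} to ${domain}"
      return 1
    fi
  done
  echo "missing: key not found at ${domain}"
  return 1
}
```

For example: `diagnose_dns example.com "${PUBLIC_KEY}"`.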

### HTTP: verify the well-known endpoint before logging in

Follow [Troubleshooting failed HTTP verification](#troubleshooting-failed-http-verification) for the exact request, timeout, response-size limit, redirect policy, and network requirements. A successful request from your own machine does not establish that the Registry can reach the endpoint.

### Confirm the algorithm matches the key

The `--algorithm` flag (default `ed25519`) must match the algorithm declared in the published proof record's `k=` field. Signing an Ed25519 timestamp against an `ecdsap384` proof record (or vice versa) fails verification. If you regenerated the keypair with a different algorithm than what is published, update the TXT record or the `mcp-registry-auth` file before retrying.
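
For keys stored in a local `key.pem`, one way to confirm the match is to read the key type from OpenSSL's text output. The helpers below are hypothetical, and they assume that output contains `ED25519` or `secp384r1`; `-text_pub` keeps the private key out of the pipeline.

```bash
# Hypothetical helper: map OpenSSL's key description on stdin to a k= value.
# Assumption: the text mentions ED25519 or the curve name secp384r1.
algorithm_from_text() {
  case "$(cat)" in
    *ED25519*) echo "ed25519" ;;
    *secp384r1*) echo "ecdsap384" ;;
    *) echo "unknown" ;;
  esac
}

# Hypothetical helper: compare key file $1 with the k= field of published record $2.
check_algorithm() {
  key_alg="$(openssl pkey -in "$1" -noout -text_pub | algorithm_from_text)"
  case "$2" in
    *"k=${key_alg};"*) echo "use --algorithm ${key_alg}" ;;
    *) echo "mismatch: key is ${key_alg}"; return 1 ;;
  esac
}
```

For HTTP authentication, for example: `check_algorithm key.pem "$(cat mcp-registry-auth)"`.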