# Frequently Asked Questions
Source: https://modelcontextprotocol.io/registry/faq

> [!NOTE]
>
> The MCP Registry is currently in preview. Breaking changes or data resets may occur before general availability. If you encounter any issues, please report them on [GitHub](https://github.com/modelcontextprotocol/registry/issues).

## General

### What is the difference between "Official MCP Registry", "MCP Registry", "MCP registry", "MCP Registry API", etc.?

* "MCP Registry API" — An API that implements the [OpenAPI spec](https://github.com/modelcontextprotocol/registry/blob/main/docs/reference/api/openapi.yaml) defined by the MCP Registry.
* "Official MCP Registry API" — The REST API served at `https://registry.modelcontextprotocol.io`, which is a superset of the MCP Registry API. Its OpenAPI spec can be downloaded from [https://registry.modelcontextprotocol.io/openapi.yaml](https://registry.modelcontextprotocol.io/openapi.yaml).
* "MCP registry" — A third-party service that provides an MCP Registry API.
* "Official MCP Registry" (or "The MCP Registry") — The service that lives at `https://registry.modelcontextprotocol.io`.

### Can I delete/unpublish my server?

Yes, as a soft delete: use the `mcp-publisher status` command to change your server's status to `deleted`:

```bash
# Delete a specific version
mcp-publisher status --status deleted --message "No longer maintained" \
  io.github.my-username/my-server 1.0.0

# Delete all versions
mcp-publisher status --status deleted --all-versions --message "Project archived" \
  io.github.my-username/my-server
```

Deleted servers are hidden from API listings by default, but you can still retrieve them by passing the `include_deleted=true` query parameter. To restore a deleted server, set its status back to `active`.
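
A minimal sketch of restoring a version and listing deleted servers might look like this. The helper names are hypothetical, the restore call assumes `--status active` takes the same arguments as the delete example (with `--message` omitted), and the `/v0.1/servers` path is an assumption that you should check against the OpenAPI spec.

```bash
# Hypothetical helper: set one version of a server back to "active".
# Assumes the same argument order as the delete example: <server-name> <version>.
restore_server() {
  mcp-publisher status --status active "$1" "$2"
}

# Hypothetical helper: list servers, including those marked "deleted".
# The /v0.1/servers path is an assumption; confirm it in the OpenAPI spec.
list_servers_with_deleted() {
  curl -fsS "https://registry.modelcontextprotocol.io/v0.1/servers?include_deleted=true"
}
```

For example, `restore_server io.github.my-username/my-server 1.0.0` would reverse the single-version delete.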

> [!NOTE]
>
> Server metadata is never permanently removed from the registry. The `deleted` status hides the server from discovery but preserves the historical record.

### How do I update my server metadata?

Publish a new `server.json` with a version string that the server has not used before. Once a version is published, its metadata is immutable (similar to npm), so it cannot be edited in place.
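
As a rough sketch, the version change could be scripted as follows. The helper name is hypothetical, and it assumes that `server.json` has a top-level `version` field and is indented with two spaces, so that more deeply nested `version` fields are left alone.

```bash
# Hypothetical helper: rewrite the top-level "version" field of a server.json file.
# Assumes two-space indentation, so only a line starting with exactly two spaces
# before "version" matches; nested "version" fields are not changed.
set_server_version() {
  local new_version="$1" file="${2:-server.json}"
  # Write to a temporary file first, then replace the original only on success.
  sed "s/^  \"version\": \"[^\"]*\"/  \"version\": \"${new_version}\"/" "$file" > "$file.tmp" \
    && mv "$file.tmp" "$file"
}
```

After editing the metadata, you might run `set_server_version 1.0.1` and then publish the file (assumed here to be `mcp-publisher publish`). A JSON-aware tool is a safer choice if your file's formatting varies.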

### Can I add custom metadata when publishing?

Yes. The registry preserves anything you place under `_meta.io.modelcontextprotocol.registry/publisher-provided` when you publish, so you can use that key for details specific to your publishing process.

> [!WARNING]
>
> There is a 4KB size limit (4096 bytes of JSON). Publishing will fail if this limit is exceeded.
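
One way to catch an oversized payload before publishing is sketched here. The helper name and the `buildTool` and `buildNumber` fields are hypothetical. The sketch assumes that `io.modelcontextprotocol.registry/publisher-provided` is a single key inside `_meta` and that the limit applies to the JSON value stored under it.

```bash
# Hypothetical custom fields, written as compact JSON.
custom_meta='{"buildTool":"example-ci","buildNumber":42}'

# Hypothetical helper: print a "_meta" fragment for server.json, or fail if the
# value is larger than 4096 bytes (assumed to be what the limit measures).
meta_fragment() {
  local size
  # wc -c counts bytes; the arithmetic expansion strips any padding it prints.
  size=$(( $(printf '%s' "$1" | wc -c) ))
  if [ "$size" -gt 4096 ]; then
    echo "custom metadata is ${size} bytes, over the 4096-byte limit" >&2
    return 1
  fi
  printf '"_meta": {"io.modelcontextprotocol.registry/publisher-provided": %s}\n' "$1"
}

meta_fragment "$custom_meta"
```

The check counts bytes rather than characters because a non-ASCII character can occupy several bytes.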

## Reporting Issues

### What if I need to report a spam or malicious server?

1. Report it as abuse to the underlying package registry (e.g., npm, PyPI, or Docker Hub); and
2. Open a GitHub issue on the [MCP Registry repo](https://github.com/modelcontextprotocol/registry/issues) with a title beginning with `Abuse report: `.
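
The second step can be sketched from the command line, assuming the GitHub CLI (`gh`) is installed and authenticated. The helper name is hypothetical, and only the title prefix and the repository come from this page.

```bash
# Hypothetical helper: open an issue whose title starts with the required prefix.
# Assumes the GitHub CLI (gh) is installed and authenticated.
# Arguments: <server-name> <description of the abuse>
report_abuse() {
  gh issue create --repo modelcontextprotocol/registry \
    --title "Abuse report: $1" \
    --body "$2"
}
```

This covers only the GitHub issue; the report to the package registry still has to be filed separately.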

### What if I need to report a security vulnerability in the registry itself?

Follow [the MCP community SECURITY.md](https://github.com/modelcontextprotocol/.github/blob/main/SECURITY.md).