# How to Automate Publishing with GitHub Actions
Source: https://modelcontextprotocol.io/registry/github-actions

> [!NOTE]
>
> The MCP Registry is currently in preview. Breaking changes or data resets may occur before general availability. If you encounter any issues, please report them on [GitHub](https://github.com/modelcontextprotocol/registry/issues).

## Step 1: Create a Workflow File

At the root of your server's repository, create a `.github/workflows/publish-mcp.yml` file. The examples below, one per authentication method, are for an npm-based local server, but the MCP Registry publishing steps are the same for all package types.

The examples pin `mcp-publisher` to a specific release and verify its Sigstore bundle before extracting it. To upgrade, explicitly set `MCP_PUBLISHER_VERSION` to the release tag you intend to use; do not switch back to the mutable `releases/latest` URL.
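
If you want CI to enforce that rule, a simple text search may be enough. This is a minimal sketch; the helper name `check_publisher_pinned` is hypothetical, and it only catches the literal `releases/latest` URL.

```bash
# Hypothetical helper: fails if any file under the given directory
# references the registry's mutable releases/latest URL.
check_publisher_pinned() {
  # A missing directory is an error, not a pass.
  [ -d "$1" ] || return 2

  if grep -rn 'modelcontextprotocol/registry/releases/latest' "$1"; then
    echo "Pin mcp-publisher with MCP_PUBLISHER_VERSION instead." >&2
    return 1
  fi
}
```

Run it as `check_publisher_pinned .github/workflows`.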

**OIDC authentication (recommended):**

```yaml
name: Publish to MCP Registry

on:
  push:
    tags: ["v*"] # Triggers on version tags like v1.0.0

jobs:
  publish:
    runs-on: ubuntu-latest
    permissions:
      id-token: write # Required for OIDC authentication
      contents: read
    env:
      MCP_PUBLISHER_VERSION: v1.8.1

    steps:
      - name: Checkout code
        uses: actions/checkout@v5

      ### Publish underlying npm package:

      - name: Set up Node.js
        uses: actions/setup-node@v5
        with:
          node-version: "lts/*"

      - name: Install dependencies
        run: npm ci

      - name: Run tests
        run: npm run test --if-present

      - name: Build package
        run: npm run build --if-present

      - name: Publish package to npm
        run: npm publish
        env:
          NODE_AUTH_TOKEN: ${{ secrets.NPM_TOKEN }}

      ### Publish MCP server:

      - name: Install cosign
        uses: sigstore/cosign-installer@6f9f17788090df1f26f669e9d70d6ae9567deba6 # v4.1.2

      - name: Download and verify mcp-publisher
        run: |
          set -euo pipefail
          os="$(uname -s | tr '[:upper:]' '[:lower:]')"
          arch="$(uname -m | sed 's/x86_64/amd64/;s/aarch64/arm64/')"
          archive="mcp-publisher_${os}_${arch}.tar.gz"
          base_url="https://github.com/modelcontextprotocol/registry/releases/download/${MCP_PUBLISHER_VERSION}"

          curl --fail --location --silent --show-error --output "$archive" "$base_url/$archive"
          curl --fail --location --silent --show-error --output "$archive.sigstore.json" "$base_url/$archive.sigstore.json"
          cosign verify-blob \
            --bundle "$archive.sigstore.json" \
            --certificate-identity "https://github.com/modelcontextprotocol/registry/.github/workflows/release.yml@refs/tags/${MCP_PUBLISHER_VERSION}" \
            --certificate-oidc-issuer "https://token.actions.githubusercontent.com" \
            "$archive"
          tar xzf "$archive" mcp-publisher
          rm -f "$archive" "$archive.sigstore.json"

      - name: Authenticate to MCP Registry
        run: ./mcp-publisher login github-oidc

      # Optional:
      # - name: Set version in server.json
      #   run: |
      #     VERSION=${GITHUB_REF#refs/tags/v}
      #     jq --arg v "$VERSION" '.version = $v' server.json > server.tmp && mv server.tmp server.json

      - name: Publish server to MCP Registry
        run: ./mcp-publisher publish
```
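
The optional "Set version in server.json" step only rewrites the top-level `version` field. If your `server.json` also records the version of the underlying package, the two values can drift apart. Here is a sketch of a variant that updates both, assuming `server.json` has a `packages` array whose entries each carry a `version` field and that every package shares the release version:

```yaml
      - name: Set version in server.json
        run: |
          # refs/tags/v1.0.0 becomes 1.0.0
          VERSION=${GITHUB_REF#refs/tags/v}
          # Assumption: server.json has a packages array with per-package versions
          jq --arg v "$VERSION" '.version = $v | .packages[].version = $v' server.json > server.tmp
          mv server.tmp server.json
```

Place it before the "Publish server to MCP Registry" step. It works the same way with any authentication method.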

**PAT authentication:**

```yaml
name: Publish to MCP Registry

on:
  push:
    tags: ["v*"] # Triggers on version tags like v1.0.0

jobs:
  publish:
    runs-on: ubuntu-latest
    # Source MCP_GITHUB_TOKEN from a protected Environment, not a plain repo
    # secret, and restrict that environment to your default branch / release
    # tags. See "Securing your registry token in CI" below for why this matters.
    environment: mcp-registry-publish
    permissions:
      contents: read
    env:
      MCP_PUBLISHER_VERSION: v1.8.1

    steps:
      - name: Checkout code
        uses: actions/checkout@v5

      ### Publish underlying npm package:

      - name: Set up Node.js
        uses: actions/setup-node@v5
        with:
          node-version: "lts/*"

      - name: Install dependencies
        run: npm ci

      - name: Run tests
        run: npm run test --if-present

      - name: Build package
        run: npm run build --if-present

      - name: Publish package to npm
        run: npm publish
        env:
          NODE_AUTH_TOKEN: ${{ secrets.NPM_TOKEN }}

      ### Publish MCP server:

      - name: Install cosign
        uses: sigstore/cosign-installer@6f9f17788090df1f26f669e9d70d6ae9567deba6 # v4.1.2

      - name: Download and verify mcp-publisher
        run: |
          set -euo pipefail
          os="$(uname -s | tr '[:upper:]' '[:lower:]')"
          arch="$(uname -m | sed 's/x86_64/amd64/;s/aarch64/arm64/')"
          archive="mcp-publisher_${os}_${arch}.tar.gz"
          base_url="https://github.com/modelcontextprotocol/registry/releases/download/${MCP_PUBLISHER_VERSION}"

          curl --fail --location --silent --show-error --output "$archive" "$base_url/$archive"
          curl --fail --location --silent --show-error --output "$archive.sigstore.json" "$base_url/$archive.sigstore.json"
          cosign verify-blob \
            --bundle "$archive.sigstore.json" \
            --certificate-identity "https://github.com/modelcontextprotocol/registry/.github/workflows/release.yml@refs/tags/${MCP_PUBLISHER_VERSION}" \
            --certificate-oidc-issuer "https://token.actions.githubusercontent.com" \
            "$archive"
          tar xzf "$archive" mcp-publisher
          rm -f "$archive" "$archive.sigstore.json"

      - name: Authenticate to MCP Registry
        run: ./mcp-publisher login github --token ${{ secrets.MCP_GITHUB_TOKEN }}

      # Optional:
      # - name: Set version in server.json
      #   run: |
      #     VERSION=${GITHUB_REF#refs/tags/v}
      #     jq --arg v "$VERSION" '.version = $v' server.json > server.tmp && mv server.tmp server.json

      - name: Publish server to MCP Registry
        run: ./mcp-publisher publish
```

**DNS authentication:**

```yaml
name: Publish to MCP Registry

on:
  push:
    tags: ["v*"] # Triggers on version tags like v1.0.0

jobs:
  publish:
    runs-on: ubuntu-latest
    permissions:
      contents: read
    env:
      MCP_PUBLISHER_VERSION: v1.8.1

    steps:
      - name: Checkout code
        uses: actions/checkout@v5

      ### Publish underlying npm package:

      - name: Set up Node.js
        uses: actions/setup-node@v5
        with:
          node-version: "lts/*"

      - name: Install dependencies
        run: npm ci

      - name: Run tests
        run: npm run test --if-present

      - name: Build package
        run: npm run build --if-present

      - name: Publish package to npm
        run: npm publish
        env:
          NODE_AUTH_TOKEN: ${{ secrets.NPM_TOKEN }}

      ### Publish MCP server:

      - name: Install cosign
        uses: sigstore/cosign-installer@6f9f17788090df1f26f669e9d70d6ae9567deba6 # v4.1.2

      - name: Download and verify mcp-publisher
        run: |
          set -euo pipefail
          os="$(uname -s | tr '[:upper:]' '[:lower:]')"
          arch="$(uname -m | sed 's/x86_64/amd64/;s/aarch64/arm64/')"
          archive="mcp-publisher_${os}_${arch}.tar.gz"
          base_url="https://github.com/modelcontextprotocol/registry/releases/download/${MCP_PUBLISHER_VERSION}"

          curl --fail --location --silent --show-error --output "$archive" "$base_url/$archive"
          curl --fail --location --silent --show-error --output "$archive.sigstore.json" "$base_url/$archive.sigstore.json"
          cosign verify-blob \
            --bundle "$archive.sigstore.json" \
            --certificate-identity "https://github.com/modelcontextprotocol/registry/.github/workflows/release.yml@refs/tags/${MCP_PUBLISHER_VERSION}" \
            --certificate-oidc-issuer "https://token.actions.githubusercontent.com" \
            "$archive"
          tar xzf "$archive" mcp-publisher
          rm -f "$archive" "$archive.sigstore.json"

      # !!!!!!!!!!!!!!!!!!!!!!!!!!!!!!!!!!!!!!!!!!!!!!!!!!!!!!!!!!!!!!!!
      # TODO: Replace `example.com` with your domain name
      # !!!!!!!!!!!!!!!!!!!!!!!!!!!!!!!!!!!!!!!!!!!!!!!!!!!!!!!!!!!!!!!!
      - name: Authenticate to MCP Registry
        run: ./mcp-publisher login dns --domain example.com --private-key ${{ secrets.MCP_PRIVATE_KEY }}

      # Optional:
      # - name: Set version in server.json
      #   run: |
      #     VERSION=${GITHUB_REF#refs/tags/v}
      #     jq --arg v "$VERSION" '.version = $v' server.json > server.tmp && mv server.tmp server.json

      - name: Publish server to MCP Registry
        run: ./mcp-publisher publish
```
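
The DNS workflow passes the key as a single command-line value, so a multi-line PEM file may need converting first. This sketch assumes that `--private-key` expects the 32-byte Ed25519 key as a hex string (confirm this against your `mcp-publisher` release) and that the input is an unencrypted PKCS#8 PEM file such as the one `openssl genpkey -algorithm Ed25519` writes. The helper name `ed25519_pem_to_hex` is hypothetical.

```bash
# Hypothetical helper: prints the raw Ed25519 private key as 64 hex characters.
# Assumption: unencrypted PKCS#8 PEM, whose last 32 DER bytes are the key.
ed25519_pem_to_hex() {
  grep -v '^-----' "$1" |  # drop the BEGIN/END armor lines
    base64 -d |            # decode the body to DER
    tail -c 32 |           # keep only the key bytes
    od -An -v -tx1 |       # render each byte as hex
    tr -d ' \n'            # join into a single string
}
```

The output of `ed25519_pem_to_hex key.pem` (where `key.pem` is a placeholder path) is the private key itself, so keep it out of logs and version control.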

## Step 2: Add Secrets

You may need to add a secret depending on which authentication method you choose:

* **GitHub OIDC Authentication**: No dedicated secret necessary.
* **GitHub PAT Authentication**: Add an `MCP_GITHUB_TOKEN` secret containing a GitHub Personal Access Token (PAT). The registry only needs to read your organization role to confirm you are an **Owner** before granting access to the organization's namespace. Grant only the permission needed for that and **no** repository scopes (the registry never reads or writes your code):

  * **Classic PAT**: the `read:org` scope (`read:user` is *not* needed; a token with no scopes still authenticates and can publish to your personal namespace).
  * **Fine-grained PAT**: the **Organization permissions → Members → Read-only** permission (the equivalent of `read:org`). Without it you'll get your personal namespace only. A fine-grained PAT is scoped to one resource owner, so create it for the organization you're publishing to.

  Store an **organization** token as an **Environment secret** on the `mcp-registry-publish` environment rather than as a plain repository secret. See "Securing your registry token in CI" below for why this matters and how to configure the environment.
* **DNS Authentication**: Add an `MCP_PRIVATE_KEY` secret containing your Ed25519 private key.
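
Before storing a classic PAT, you can check that it carries no more than `read:org`. GitHub's REST API reports a classic token's scopes in the `X-OAuth-Scopes` response header. This is a minimal sketch; the helper name `classic_pat_scopes` is hypothetical, and it assumes the token is exported as `MCP_GITHUB_TOKEN`.

```bash
# Hypothetical helper: prints the scopes granted to a classic PAT.
# Assumption: the token is in the MCP_GITHUB_TOKEN environment variable.
classic_pat_scopes() {
  curl --fail --silent --show-error --head \
    --header "Authorization: Bearer ${MCP_GITHUB_TOKEN}" \
    https://api.github.com/user |
    tr -d '\r' |                                 # strip HTTP line endings
    sed -n 's/^[Xx]-[Oo][Aa]uth-[Ss]copes: *//p' # keep only the header value
}
```

If the list includes repository scopes such as `repo`, create a narrower token. This check does not apply to fine-grained PATs, which use permissions rather than scopes.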

You may also need to add secrets for your package registry. For example, the workflows above need an `NPM_TOKEN` secret containing your npm token.

For information about how to add secrets to a repository, see [Using secrets in GitHub Actions](https://docs.github.com/en/actions/how-tos/write-workflows/choose-what-workflows-do/use-secrets).
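
You can also set the secrets from a terminal. Here is a sketch for the PAT workflow, assuming the GitHub CLI (`gh`) is installed and logged in, you run it inside a clone of the repository, and the `mcp-registry-publish` environment already exists. The function name `set_publish_secrets` is hypothetical.

```bash
# Hypothetical helper: gh prompts for each value, which keeps
# the secrets out of your shell history.
set_publish_secrets() {
  # Repository secret used by the npm publish step
  gh secret set NPM_TOKEN || return 1

  # Environment secret, readable only by jobs that declare this environment
  gh secret set MCP_GITHUB_TOKEN --env mcp-registry-publish
}
```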

### Securing your registry token in CI

Whichever token you use to authenticate, treat it as a high-value credential. When you authenticate to an **organization** namespace, the resulting registry token can publish and overwrite **any** server under `io.github.<org>/*`, not just the one in this repository. The relevant question for your threat model is therefore: *who can cause code to run in a job where this secret is exposed?* By default, that is **every repository writer** (via branch or tag pushes), not only organization Owners, so a plain repository secret quietly widens publish access to everyone with write access.
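
To see how large that group is, you can list the collaborators with push access. This is a sketch assuming the GitHub CLI (`gh`) is logged in and run inside a clone of the repository; the function name `list_repo_writers` is hypothetical.

```bash
# Hypothetical helper: prints the login of every collaborator who can push.
# gh fills in {owner} and {repo} from the current repository.
list_repo_writers() {
  gh api --paginate "repos/{owner}/{repo}/collaborators" \
    --jq '.[] | select(.permissions.push) | .login'
}
```

Treat the result as a lower bound: GitHub Apps and deploy keys with write access can also push but are not listed as collaborators.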

GitHub gives you the tools to close that gap. We recommend, in increasing order of strength:

1. **Store the token as an [Environment secret](https://docs.github.com/en/actions/how-tos/deploy/configure-and-manage-deployments/manage-environments), not a repository or organization secret.** A job can only read an environment secret when it declares `environment:` (as the PAT example above does). The `environment:` key alone protects nothing: if the environment does not exist yet, GitHub **auto-creates it with no protection rules** on first run, and a job that declares `environment:` still receives ordinary repository and organization secrets. The protection comes from storing the token *as a secret on that environment* and configuring the environment (steps 2–3 below).
2. **Restrict that environment to your default branch and/or release tags** with a [deployment branch rule](https://docs.github.com/en/actions/how-tos/deploy/configure-and-manage-deployments/manage-environments#deployment-branches-and-tags), and protect that branch with [required pull request reviews](https://docs.github.com/en/repositories/configuring-branches-and-merges-in-your-repository/managing-protected-branches/about-protected-branches). Now only reviewed, maintainer-approved code can ever reach the token.
3. **(Strongest) Add a [required reviewer](https://docs.github.com/en/actions/how-tos/deploy/configure-and-manage-deployments/manage-environments#required-reviewers) to the environment** so each publish pauses for an explicit human approval.
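
The environment settings in these steps can also be scripted against GitHub's REST API. This is a minimal sketch, assuming the GitHub CLI (`gh`) is logged in with admin access to the repository and that release tags match `v*`. The function name and its `reviewer_id` argument are hypothetical, and required reviewers on private repositories depend on your GitHub plan.

```bash
# Hypothetical helper: creates or updates the publish environment.
# $1 is the numeric GitHub user ID of the required reviewer.
configure_publish_environment() {
  reviewer_id="$1"
  env_path="repos/{owner}/{repo}/environments/mcp-registry-publish"

  # Require an approval and switch to custom branch/tag policies
  gh api --method PUT "$env_path" --input - <<EOF || return 1
{
  "reviewers": [{"type": "User", "id": ${reviewer_id}}],
  "deployment_branch_policy": {
    "protected_branches": false,
    "custom_branch_policies": true
  }
}
EOF

  # Allow deployments from tags matching v* (assumed release pattern)
  gh api --method POST "$env_path/deployment-branch-policies" \
    -f name='v*' -f type=tag
}
```

You can look up a reviewer's numeric ID with `gh api users/<login> --jq .id`. The sketch does not limit who can create `v*` tags or protect the default branch; configure those separately.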

Two pitfalls to avoid regardless of the above:

* **Never publish from a `pull_request_target` workflow that checks out PR-head code.** That trigger runs with your secrets in the base-repository context, so an untrusted fork PR could exfiltrate the token. Environment branch rules do **not** protect you here (the ref is still your base branch); only required reviewers do.
* **Avoid self-hosted runners for the publish job on public repositories**, where fork PRs may be able to schedule jobs onto them.
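
To make the first pitfall easier to spot in review, here is an illustrative, hypothetical sketch of the pattern to reject. It is not meant to be run:

```yaml
# UNSAFE: hypothetical example of what NOT to do
on: pull_request_target

jobs:
  publish:
    runs-on: ubuntu-latest
    environment: mcp-registry-publish
    steps:
      - uses: actions/checkout@v5
        with:
          ref: ${{ github.event.pull_request.head.sha }} # Code from the fork

      - run: npm ci # Runs lifecycle scripts the fork controls

      # The fork's code has already had a chance to tamper with the workspace
      - run: ./mcp-publisher login github --token "$MCP_GITHUB_TOKEN"
        env:
          MCP_GITHUB_TOKEN: ${{ secrets.MCP_GITHUB_TOKEN }}
```

Scoping the secret to the last step does not help, because earlier steps in the same job can replace the files that step executes.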

By default, workflows triggered by pull requests **from forks** receive no secrets, and fork authors cannot push branches or tags to your repository, so external contributors cannot reach the token without one of the misconfigurations above.

## Step 3: Tag and Release

Create and push a version tag to trigger the workflow:

```bash
git tag v1.0.0
git push origin v1.0.0
```

The workflow will run tests, build the package, publish the package to npm, and publish the server to the MCP Registry.
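
Note that `npm publish` uses the version in `package.json`, not the tag name, so it is worth checking that the two agree before you push. This is a minimal sketch; the helper name `check_release_tag` is hypothetical and assumes tags have the form `v<version>`.

```bash
# Hypothetical helper: succeeds only when the tag, minus its leading "v",
# equals the package version.
check_release_tag() {
  tag="$1"
  package_version="$2"

  if [ "${tag#v}" != "$package_version" ]; then
    echo "Tag $tag does not match package version $package_version" >&2
    return 1
  fi
}
```

For an npm project, you could run `check_release_tag v1.0.0 "$(node -p "require('./package.json').version")" && git tag v1.0.0`.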

## Troubleshooting

| Error Message | Action |
| - | - |
| "Authentication failed" | Ensure `id-token: write` permission is set for OIDC, or check secrets. |
| "invalid audience" | Your `mcp-publisher` binary is too old for this registry deployment. Update `MCP_PUBLISHER_VERSION` to a compatible release and rerun the workflow. |
| "Package validation failed" | Verify your package successfully published to the package registry (e.g., npm, PyPI), and that your package has the [necessary verification information](./package-types). |