# The MCP Registry Moderation Policy
Source: https://modelcontextprotocol.io/registry/moderation-policy

> [!NOTE]
>
> The MCP Registry is currently in preview. Breaking changes or data resets may occur before general availability. If you encounter any issues, please report them on [GitHub](https://github.com/modelcontextprotocol/registry/issues).

**TL;DR**: The MCP Registry is quite permissive! We only remove illegal content, malware, spam, and completely broken servers.

## Scope

This policy applies to the official MCP Registry at `registry.modelcontextprotocol.io`.

Subregistries may have their own moderation policies. If you have questions about content on a specific subregistry, please contact that subregistry directly.

## Disclaimer

The MCP Registry **does not** make guarantees about moderation, and consumers should assume minimal-to-no moderation.

The MCP Registry is a community-supported project, and we have limited capacity for active moderation. We largely rely on upstream package registries (like npm, PyPI, and Docker) or downstream subregistries (like the GitHub MCP Registry) to do more in-depth moderation.

This means the MCP Registry may contain content that should be removed under this policy but that we haven't yet removed. Consumers should treat scraped data accordingly.

## What We Remove

We will remove:

* Servers that contain illegal content, which includes obscene content, copyright violations, and hacking tools
* Servers that contain malware, regardless of intent
* Spam, especially mass-created servers that disrupt the registry. Examples:
  * The same server submitted multiple times under different names
  * A server that does nothing but return a fixed response with some marketing copy
  * A server with a description stuffed with marketing copy and an unrelated implementation
* Non-functioning servers

## What We Don't Remove

Generally, we believe in keeping the registry open and pushing moderation to subregistries. We therefore **won't** remove:

* Low-quality or buggy servers
* Servers with security vulnerabilities
* Servers that do the same thing as other servers
* Servers that provide or contain adult content

## How Removal Works

When we remove a server, we set the server's `status` to `"deleted"`, but the server's metadata remains accessible via the MCP Registry API. Aggregators may then remove the server from their indexes.
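Because a removed server's metadata remains accessible via the MCP Registry API, an aggregator that wants to drop removed servers has to check `status` itself. Here is a minimal sketch of how that might look. The `status` field and the `"deleted"` value come from this policy. The records are the aggregator's own copies, each holding a server's name and its `status`, and the server names and the `sync_index` helper are for illustration, so check the API reference for where `status` actually appears in a response.

```python
from typing import Any

# The aggregator's own record: a flat dict with "name" and "status" keys.
Server = dict[str, Any]


def sync_index(index: dict[str, Server], fetched: list[Server]) -> dict[str, Server]:
    """Hypothetical helper: return a copy of `index` updated with `fetched`."""
    updated = dict(index)  # Shallow copy, so the caller's index is not mutated
    for server in fetched:
        if server.get("status") == "deleted":
            # Removed upstream: drop it if present, and ignore it otherwise
            updated.pop(server["name"], None)
        else:
            # Any other status: add the record or refresh the stored copy
            updated[server["name"]] = server
    return updated


# Hypothetical data; the names are illustrative only
previous = {"example/spam": {"name": "example/spam", "status": "active"}}
fetched = [
    {"name": "example/spam", "status": "deleted"},
    {"name": "example/weather", "status": "active"},
]

current = sync_index(previous, fetched)
print(sorted(current))  # ['example/weather']
```

Note that an aggregator only notices a removal if it re-fetches servers it has already indexed, not just newly published ones.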

In extreme cases, such as when the metadata itself is unlawful, we may overwrite or erase the server's metadata.

## Appeals

Think we made a mistake? Open an issue on our [GitHub repository](https://github.com/modelcontextprotocol/registry) with:

* The name of the server
* Why you believe the server doesn't meet the removal criteria above

## Changes to This Policy

We're still learning how best to run the MCP Registry, so we may change this policy in the future.