# MCP Registry Supported Package Types
Source: https://modelcontextprotocol.io/registry/package-types

> [!NOTE]
>
> The MCP Registry is currently in preview. Breaking changes or data resets may occur before general availability. If you encounter any issues, please report them on [GitHub](https://github.com/modelcontextprotocol/registry/issues).

# Package Types

The MCP Registry supports six package types (npm, PyPI, NuGet, Cargo, Docker/OCI, and MCPB), and each has its own verification method.

## npm Packages

For npm packages, the MCP Registry currently supports the npm public registry (`https://registry.npmjs.org`) only.

npm packages use `"registryType": "npm"` in `server.json`. For example:

```json server.json highlight={9} theme={null}
{
  "$schema": "https://static.modelcontextprotocol.io/schemas/2025-12-11/server.schema.json",
  "name": "io.github.username/email-integration-mcp",
  "title": "Email Integration",
  "description": "Send emails and manage email accounts",
  "version": "1.0.0",
  "packages": [
    {
      "registryType": "npm",
      "identifier": "@username/email-integration-mcp",
      "version": "1.0.0",
      "transport": {
        "type": "stdio"
      }
    }
  ]
}
```

### Ownership Verification

The MCP Registry verifies ownership of npm packages by checking `mcpName` in `package.json`. The `mcpName` property **MUST** match the server name from `server.json`. For example:

```json package.json theme={null}
{
  "name": "@username/email-integration-mcp",
  "version": "1.0.0",
  "mcpName": "io.github.username/email-integration-mcp"
}
```
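A mismatch here is easy to catch before publishing. The following is a minimal sketch of a local pre-publish check, assuming an exact, case-sensitive comparison. The `mcp_name_matches` helper is hypothetical and is not the registry's own validator.

```python
import json


def mcp_name_matches(server_json: str, package_json: str) -> bool:
    """Hypothetical helper: does mcpName equal the server.json name?"""
    server_name = json.loads(server_json)["name"]
    # Assumption: the comparison is exact and case-sensitive.
    # A missing mcpName yields None, which never equals the server name.
    return json.loads(package_json).get("mcpName") == server_name


server = json.dumps({"name": "io.github.username/email-integration-mcp"})
package = json.dumps(
    {
        "name": "@username/email-integration-mcp",
        "mcpName": "io.github.username/email-integration-mcp",
    }
)
print(mcp_name_matches(server, package))  # True
```

The npm `name` field plays no part in this comparison; only `mcpName` has to match the server name.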

## PyPI Packages

For PyPI packages, the MCP Registry currently supports the official PyPI registry (`https://pypi.org`) only.

PyPI packages use `"registryType": "pypi"` in `server.json`. For example:

```json server.json highlight={9} theme={null}
{
  "$schema": "https://static.modelcontextprotocol.io/schemas/2025-12-11/server.schema.json",
  "name": "io.github.username/database-query-mcp",
  "title": "Database Query",
  "description": "Execute SQL queries and manage database connections",
  "version": "1.0.0",
  "packages": [
    {
      "registryType": "pypi",
      "identifier": "database-query-mcp",
      "version": "1.0.0",
      "transport": {
        "type": "stdio"
      }
    }
  ]
}
```

### Ownership Verification

The MCP Registry verifies ownership of PyPI packages by checking for an `mcp-name: $SERVER_NAME` string in the package README (which becomes the package description on PyPI). The string may be hidden in a comment, but the `$SERVER_NAME` portion **MUST** match the server name from `server.json`. For example:

```markdown README.md highlight={5} theme={null}
# Database Query MCP Server

This MCP server executes SQL queries and manages database connections.

<!-- mcp-name: io.github.username/database-query-mcp -->
```

The `mcp-name: $SERVER_NAME` string must be followed by a boundary: a newline, whitespace, an HTML tag, or the comment close `-->`. Keep it on its own line or inside `<!-- … -->`. Trailing characters attached directly to the server name, such as a sentence-ending period (`…/database-query-mcp.`), prevent the match.
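The boundary rule can be approximated with a regular expression lookahead. This is a minimal sketch that uses a `<` character to detect the start of an HTML tag. The `has_mcp_name` helper is hypothetical, and the registry's actual matching may differ in edge cases.

```python
import re


def has_mcp_name(readme: str, server_name: str) -> bool:
    """Hypothetical helper: find the token followed by a boundary."""
    token = re.escape(f"mcp-name: {server_name}")
    # Boundaries: whitespace (including newline), "<" as the start of an
    # HTML tag, or "-->".
    boundary = r"(?=\s|<|-->)"
    return re.search(token + boundary, readme) is not None


name = "io.github.username/database-query-mcp"
print(has_mcp_name(f"<!-- mcp-name: {name} -->", name))  # True
print(has_mcp_name(f"See mcp-name: {name}.", name))  # False
```

Requiring a boundary also keeps a shorter name from matching a longer one that merely starts with it, such as `database-query-mcp-v2`.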

## NuGet Packages

For NuGet packages, the MCP Registry currently supports the official NuGet registry (`https://api.nuget.org/v3/index.json`) only.

NuGet packages use `"registryType": "nuget"` in `server.json`. For example:

```json server.json highlight={9} theme={null}
{
  "$schema": "https://static.modelcontextprotocol.io/schemas/2025-12-11/server.schema.json",
  "name": "io.github.username/azure-devops-mcp",
  "title": "Azure DevOps",
  "description": "Manage Azure DevOps work items and pipelines",
  "version": "1.0.0",
  "packages": [
    {
      "registryType": "nuget",
      "identifier": "Username.AzureDevOpsMcp",
      "version": "1.0.0",
      "transport": {
        "type": "stdio"
      }
    }
  ]
}
```

### Ownership Verification

The MCP Registry verifies ownership of NuGet packages by checking for an `mcp-name: $SERVER_NAME` string in the package README. The string may be hidden in a comment, but the `$SERVER_NAME` portion **MUST** match the server name from `server.json`. For example:

```markdown README.md highlight={5} theme={null}
# Azure DevOps MCP Server

This MCP server manages Azure DevOps work items and pipelines.

<!-- mcp-name: io.github.username/azure-devops-mcp -->
```

The `mcp-name: $SERVER_NAME` string must be followed by a boundary: a newline, whitespace, an HTML tag, or the comment close `-->`. Keep it on its own line or inside `<!-- … -->`. Trailing characters attached directly to the server name, such as a sentence-ending period (`…/azure-devops-mcp.`), prevent the match.
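Because the check applies to the package README, it can help to inspect the built `.nupkg` rather than the copy in the repository. A `.nupkg` is a ZIP archive whose `.nuspec` manifest names the README in a `<readme>` element. This is a minimal sketch (Python 3.8+), assuming a UTF-8 README and an approximate version of the boundary rule. The `nupkg_has_mcp_name` helper is hypothetical.

```python
import re
import xml.etree.ElementTree as ET
import zipfile


def nupkg_has_mcp_name(nupkg, server_name: str) -> bool:
    """Hypothetical helper: nupkg is a path or a binary file object."""
    with zipfile.ZipFile(nupkg) as archive:
        # The .nuspec manifest sits at the root of the archive.
        nuspec = next(
            n for n in archive.namelist() if n.endswith(".nuspec") and "/" not in n
        )
        # "{*}" matches the element in any XML namespace (or none).
        readme_path = ET.fromstring(archive.read(nuspec)).findtext(".//{*}readme")
        if not readme_path:
            return False  # The package does not declare a README.
        entry = readme_path.strip().replace("\\", "/")
        # Assumption: the README is UTF-8, with or without a BOM.
        readme = archive.read(entry).decode("utf-8-sig")

    # Boundaries: whitespace, "<" as the start of an HTML tag, or "-->".
    pattern = re.escape(f"mcp-name: {server_name}") + r"(?=\s|<|-->)"
    return re.search(pattern, readme) is not None
```

For example, call `nupkg_has_mcp_name(path, "io.github.username/azure-devops-mcp")` with the path of the built package before pushing it.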

## Cargo (Rust) Packages

For Cargo packages, the MCP Registry currently supports the official crates.io registry (`https://crates.io`) only.

Cargo packages use `"registryType": "cargo"` in `server.json`. For example:

```json server.json highlight={9} theme={null}
{
  "$schema": "https://static.modelcontextprotocol.io/schemas/2025-12-11/server.schema.json",
  "name": "io.github.username/widget-mcp",
  "title": "Widget",
  "description": "Rust-native MCP server",
  "version": "0.3.0",
  "packages": [
    {
      "registryType": "cargo",
      "identifier": "widget-mcp",
      "version": "0.3.0",
      "transport": {
        "type": "stdio"
      }
    }
  ]
}
```

### Runtime Model

Cargo's runtime model differs from that of npm, PyPI, and NuGet. `cargo install <crate>` places the compiled binary in `~/.cargo/bin` by default; with that directory on `PATH`, MCP clients invoke the binary directly by name. There is no per-invocation runner equivalent to `npx` (npm), `uvx` (PyPI), or `dnx` (NuGet, .NET 10 SDK Preview 6+): installation happens once, and execution is by binary name. For this reason, the Cargo example above intentionally omits `runtimeHint`.
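The difference shows up in the commands a client might build from a `packages` entry. This is a minimal sketch, assuming that each runner accepts an `identifier@version` argument and that the crate's binary has the same name as the crate (a crate can name its binaries differently). Both helpers are hypothetical and do not describe any particular MCP client.

```python
# Per-invocation runners for the registry types that have one.
RUNNERS = {"npm": "npx", "pypi": "uvx", "nuget": "dnx"}


def cargo_install_command(package: dict) -> list:
    """Hypothetical helper: the one-time install step for a crate."""
    return ["cargo", "install", package["identifier"], "--version", package["version"]]


def launch_command(package: dict) -> list:
    """Hypothetical helper: the command run each time the server starts."""
    if package["registryType"] == "cargo":
        # Assumption: the installed binary is named after the crate.
        return [package["identifier"]]
    runner = RUNNERS[package["registryType"]]
    # Assumption: the runner accepts an identifier@version argument.
    return [runner, f"{package['identifier']}@{package['version']}"]


crate = {"registryType": "cargo", "identifier": "widget-mcp", "version": "0.3.0"}
print(launch_command(crate))  # ['widget-mcp']
```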

Rust MCP authors have two first-class distribution paths:

* **Cargo (`registryType: cargo`)** — source-distributed via crates.io. End users need the Rust toolchain (`rustup`) to run `cargo install`. Idiomatic for the Rust ecosystem and consistent with how Rust CLIs are typically published.
* **MCPB (`registryType: mcpb`)** — prebuilt binary distributed via GitHub or GitLab Releases. End users need no toolchain. Right choice if the priority is "no Rust toolchain required."

Both paths are supported, and the choice is the author's. Native Cargo support exists so that Rust authors who prefer source distribution do not have to package binaries as MCPB as a workaround.

### Ownership Verification

The MCP Registry verifies ownership of Cargo packages by checking for an `mcp-name: $SERVER_NAME` string in the package README (which is rendered to HTML and served by the crates.io static CDN). The `$SERVER_NAME` portion **MUST** match the server name from `server.json`. For example:

```markdown README.md highlight={5} theme={null}
# Widget MCP Server

A Rust-native MCP server for widget operations.

- MCP Registry name: `mcp-name: io.github.username/widget-mcp`
```

**Cargo-specific gotcha:** Unlike PyPI and NuGet (which preserve HTML comments in their README rendering), **crates.io strips HTML comments when converting Markdown to HTML**. The `<!-- mcp-name: ... -->` hidden-comment form that works for PyPI and NuGet **does not work for Cargo**, because the token does not appear in the rendered HTML that the validator inspects. Cargo authors must include the `mcp-name:` token as visible Markdown text. A simple bullet in the README's Links section is the recommended pattern.
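One rough way to test for this locally is to drop HTML comments from the README and see whether the token survives. This is a minimal sketch that swaps in a regular expression for the real crates.io renderer and skips the rest of the Markdown conversion. The `token_is_visible` helper is hypothetical.

```python
import re


def token_is_visible(readme: str, server_name: str) -> bool:
    """Hypothetical helper: is the token present outside HTML comments?"""
    # Assumption: removing <!-- ... --> approximates crates.io's stripping.
    # DOTALL lets a single comment span several lines.
    visible = re.sub(r"<!--.*?-->", "", readme, flags=re.DOTALL)
    return f"mcp-name: {server_name}" in visible


name = "io.github.username/widget-mcp"
print(token_is_visible(f"<!-- mcp-name: {name} -->", name))  # False
print(token_is_visible(f"- MCP Registry name: `mcp-name: {name}`", name))  # True
```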

## Docker/OCI Images

For Docker/OCI images, the MCP Registry currently supports:

* Docker Hub (`docker.io`)
* GitHub Container Registry (`ghcr.io`)
* Quay.io (`quay.io`)
* Google Artifact Registry (any `*.pkg.dev` domain)
* Azure Container Registry (`*.azurecr.io`)
* Microsoft Container Registry (`mcr.microsoft.com`)
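The list mixes exact hosts with wildcard domains, which can be sketched as an exact-match set plus a suffix check. This assumes that the image reference always starts with an explicit registry host. The `is_supported_registry` helper is hypothetical.

```python
EXACT_HOSTS = {"docker.io", "ghcr.io", "quay.io", "mcr.microsoft.com"}
# The leading dot requires a subdomain, mirroring the "*." wildcard.
WILDCARD_SUFFIXES = (".pkg.dev", ".azurecr.io")


def is_supported_registry(identifier: str) -> bool:
    """Hypothetical helper: is the image hosted on a listed registry?"""
    # Assumption: the host is everything before the first slash.
    host = identifier.split("/", 1)[0].lower()
    return host in EXACT_HOSTS or host.endswith(WILDCARD_SUFFIXES)


print(is_supported_registry("ghcr.io/user/app:1.0.0"))  # True
print(is_supported_registry("registry.example.com/user/app:1.0.0"))  # False
```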

Docker/OCI images use `"registryType": "oci"` in `server.json`. For example:

```json server.json highlight={9} theme={null}
{
  "$schema": "https://static.modelcontextprotocol.io/schemas/2025-12-11/server.schema.json",
  "name": "io.github.username/kubernetes-manager-mcp",
  "title": "Kubernetes Manager",
  "description": "Deploy and manage Kubernetes resources",
  "version": "1.0.0",
  "packages": [
    {
      "registryType": "oci",
      "identifier": "docker.io/yourusername/kubernetes-manager-mcp:1.0.0",
      "transport": {
        "type": "stdio"
      }
    }
  ]
}
```

The format of `identifier` is `registry/namespace/repository:tag`, for example `docker.io/user/app:1.0.0`, `ghcr.io/user/app:1.0.0`, or `quay.io/myorg/my-mcp-server:1.0.0`. A digest can be used in place of the tag.
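Splitting an `identifier` into those parts might look like the following minimal sketch. It assumes that a digest uses the usual OCI `repository@sha256:<hex>` form and that a reference carries either a tag or a digest, not both. The `parse_identifier` helper is hypothetical.

```python
def parse_identifier(identifier: str) -> dict:
    """Hypothetical helper: split registry/namespace/repository:tag."""
    registry, _, rest = identifier.partition("/")
    if "@" in rest:
        # Assumption: digests follow "@", as in app@sha256:<hex>.
        path, _, reference = rest.partition("@")
    else:
        path, _, reference = rest.rpartition(":")
    # Everything before the last slash is treated as the namespace.
    namespace, _, repository = path.rpartition("/")
    if not all((registry, namespace, repository, reference)):
        raise ValueError(f"unexpected identifier format: {identifier!r}")
    return {
        "registry": registry,
        "namespace": namespace,
        "repository": repository,
        "reference": reference,
    }


parts = parse_identifier("quay.io/myorg/my-mcp-server:1.0.0")
print(parts["repository"], parts["reference"])  # my-mcp-server 1.0.0
```

A tag can later be moved to a different image, whereas a digest always identifies the same content.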

### Ownership Verification

The MCP Registry verifies ownership of Docker/OCI images by checking for an `io.modelcontextprotocol.server.name` annotation, whose value **MUST** match the server name from `server.json`. In a Dockerfile, set it with a `LABEL` instruction. For example:

```dockerfile Dockerfile theme={null}
LABEL io.modelcontextprotocol.server.name="io.github.username/kubernetes-manager-mcp"
```
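To confirm that the label made it into a locally built image, one option is to read the JSON printed by `docker image inspect`, which reports labels under `Config.Labels`. This is a minimal sketch, assuming the Docker CLI is installed and the image exists locally. Both helpers are hypothetical.

```python
import json
import subprocess

LABEL = "io.modelcontextprotocol.server.name"


def inspect_image(image: str) -> str:
    """Hypothetical helper: requires the Docker CLI and a local image."""
    result = subprocess.run(
        ["docker", "image", "inspect", image],
        check=True,
        capture_output=True,
        text=True,
    )
    return result.stdout


def label_matches(inspect_output: str, server_name: str) -> bool:
    """Hypothetical helper: compare the image label to the server name."""
    # The output is a JSON array with one object per inspected image.
    config = json.loads(inspect_output)[0]["Config"]
    # Labels may be null or absent when the image defines none.
    labels = config.get("Labels") or {}
    return labels.get(LABEL) == server_name
```

For example, pass the `identifier` from `server.json` to `inspect_image`, then pass its output and the server `name` to `label_matches`.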

## MCPB Packages

For MCPB packages, the MCP Registry currently supports MCPB artifacts hosted via GitHub or GitLab releases.

MCPB packages use `"registryType": "mcpb"` in `server.json`. For example:

```json server.json highlight={9} theme={null}
{
  "$schema": "https://static.modelcontextprotocol.io/schemas/2025-12-11/server.schema.json",
  "name": "io.github.username/image-processor-mcp",
  "title": "Image Processor",
  "description": "Process and transform images with various filters",
  "version": "1.0.0",
  "packages": [
    {
      "registryType": "mcpb",
      "identifier": "https://github.com/username/image-processor-mcp/releases/download/v1.0.0/image-processor.mcpb",
      "fileSha256": "fe333e598595000ae021bd27117db32ec69af6987f507ba7a63c90638ff633ce",
      "transport": {
        "type": "stdio"
      }
    }
  ]
}
```

### Verification

The MCPB package URL (`identifier` in `server.json`) **MUST** contain the string "mcp". That can be as part of the `.mcpb` file extension or in the name of the repository.
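The URL rule could be checked locally as in this minimal sketch. The `looks_like_mcpb_url` helper is hypothetical and does not verify that the URL points to a GitHub or GitLab release asset.

```python
def looks_like_mcpb_url(url: str) -> bool:
    """Hypothetical helper: "mcp" appears in the URL."""
    return "mcp" in url


url = (
    "https://github.com/username/image-processor-mcp"
    "/releases/download/v1.0.0/image-processor.mcpb"
)
print(looks_like_mcpb_url(url))  # True
```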

The package entry in `server.json` **MUST** include a `fileSha256` property containing the hex-encoded SHA-256 hash of the MCPB artifact, which you can compute with `openssl`:

```bash theme={null}
openssl dgst -sha256 image-processor.mcpb
```
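In a release script, the same digest can be computed and written straight into the package entry. This is a minimal sketch, assuming that every `mcpb` entry in `server.json` refers to the same artifact. Both helpers are hypothetical.

```python
import hashlib


def sha256_of_file(path: str) -> str:
    """Hypothetical helper: hex SHA-256 digest of a file."""
    digest = hashlib.sha256()
    with open(path, "rb") as f:
        # Read in 64 KiB chunks so large artifacts are not loaded at once.
        for chunk in iter(lambda: f.read(65536), b""):
            digest.update(chunk)
    return digest.hexdigest()


def set_file_sha256(server: dict, artifact_path: str) -> None:
    """Hypothetical helper: update parsed server.json data in place."""
    file_hash = sha256_of_file(artifact_path)
    for package in server["packages"]:
        # Assumption: all mcpb entries point at the same artifact.
        if package["registryType"] == "mcpb":
            package["fileSha256"] = file_hash
```

Hash the exact file that is uploaded to the release, since rebuilding the artifact may change its bytes and therefore its digest.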

The MCP Registry does not validate this hash; however, MCP clients **do** validate the hash before installation to ensure file integrity. Downstream registries may also implement their own validation.
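On the client side, that validation amounts to hashing the downloaded bytes and refusing to install on a mismatch. This is a minimal sketch, assuming the artifact is already in memory. The `verify_artifact` helper and the sample bytes are hypothetical and do not describe any particular MCP client.

```python
import hashlib


def verify_artifact(data: bytes, package: dict) -> None:
    """Hypothetical helper: raise if the download does not match fileSha256."""
    actual = hashlib.sha256(data).hexdigest()
    # hexdigest() is lowercase, so normalize the published value to match.
    expected = package["fileSha256"].lower()
    if actual != expected:
        raise ValueError(f"SHA-256 mismatch: expected {expected}, got {actual}")


# Hypothetical stand-in for the downloaded .mcpb file.
artifact = b"example artifact bytes"
package = {"fileSha256": hashlib.sha256(artifact).hexdigest()}
verify_artifact(artifact, package)  # Returns without raising.
```

Because the registry does not check the hash, a wrong `fileSha256` value may go unnoticed at publish time and only surface as a failed installation.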