# Quickstart: Publish an MCP Server to the MCP Registry
Source: https://modelcontextprotocol.io/registry/quickstart

> [!NOTE]
>
> The MCP Registry is currently in preview. Breaking changes or data resets may occur before general availability. If you encounter any issues, please report them on [GitHub](https://github.com/modelcontextprotocol/registry/issues).

This tutorial shows you how to publish an MCP server written in TypeScript to the MCP Registry using the official `mcp-publisher` CLI tool.

> [!NOTE]
>
> If you are publishing a non-npm package (PyPI, NuGet, OCI, MCPB), the overall flow is the same, but the ownership-verification step in [Step 1](#step-1-add-verification-information-to-the-package) differs by package type. See [Package Types](./package-types) for the verification mechanism that applies to your package, then return here and follow the remaining steps.

## Remote-only servers

If your MCP server is available only at a public remote endpoint, you can publish its metadata without a package. Skip the Node.js and npm prerequisites and Steps 1–2, then continue with [Step 3](#step-3-install-mcp-publisher). Your `server.json` must include a `remotes` entry and can omit `packages`:

```json server.json theme={null}
{
  "$schema": "https://static.modelcontextprotocol.io/schemas/2025-12-11/server.schema.json",
  "name": "io.github.my-username/weather",
  "title": "Weather",
  "description": "A remote MCP server for weather information.",
  "repository": {
    "url": "https://github.com/my-username/mcp-weather-server",
    "source": "github"
  },
  "version": "1.0.0",
  "remotes": [
    {
      "type": "streamable-http",
      "url": "https://weather.example.com/mcp"
    }
  ]
}
```

The remote URL must be publicly accessible. See [Publishing Remote Servers](./remote-servers) for transport, URL variable, and header options.
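
A common mistake is leaving a development address in `remotes`. Here is a minimal sketch of a local check for URLs that clearly cannot be public. The `looksPrivate` helper is hypothetical, and the patterns it covers (loopback, `.local`, and private IPv4 ranges) are an assumption rather than the Registry's own rules:

```typescript
// Hypothetical helper: flags remote URLs that are clearly not publicly reachable.
// Assumption: only a few common private patterns are covered.
function looksPrivate(remoteUrl: string): boolean {
  const host = new URL(remoteUrl).hostname;

  // Loopback names and mDNS hosts only resolve locally.
  if (host === "localhost" || host === "[::1]" || host.endsWith(".local")) {
    return true;
  }

  // Other hostnames that are not IPv4 literals cannot be judged without a lookup.
  const match = /^(\d+)\.(\d+)\.\d+\.\d+$/.exec(host);
  if (!match) {
    return false;
  }

  // Loopback (127/8) and private ranges (10/8, 172.16/12, 192.168/16).
  const first = Number(match[1]);
  const second = Number(match[2]);
  return (
    first === 127 ||
    first === 10 ||
    (first === 172 && second >= 16 && second <= 31) ||
    (first === 192 && second === 168)
  );
}

console.log(looksPrivate("https://weather.example.com/mcp")); // false
console.log(looksPrivate("http://192.168.1.20:3000/mcp")); // true
```

A `false` result does not prove the endpoint is reachable; test it from outside your own network as well.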

With any authentication method, the Registry verifies that you control the namespace in `name`; it does not verify that you control the remote URL. See [Ownership Verification](./remote-servers#ownership-verification) for details.

## Prerequisites

* **Node.js** — This tutorial assumes the MCP server is written in TypeScript.
* **npm account (package-based servers only)** — The MCP Registry only hosts metadata, not artifacts. Before publishing a package-based MCP server to the MCP Registry, we will publish the package to npm, so you will need an [npm](https://www.npmjs.com) account.
* **GitHub account** — The MCP Registry supports [multiple authentication methods](./authentication). For simplicity, this tutorial will use GitHub-based authentication, so you will need a [GitHub](https://github.com/) account.

If you do not have an MCP server written in TypeScript, you can copy the `weather-server-typescript` server from the [`modelcontextprotocol/quickstart-resources` repository](https://github.com/modelcontextprotocol/quickstart-resources) to follow along with this tutorial:

```bash theme={null}
git clone --depth 1 https://github.com/modelcontextprotocol/quickstart-resources.git
cp -r quickstart-resources/weather-server-typescript .
rm -rf quickstart-resources
cd weather-server-typescript
```

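Then edit `package.json` to reflect your information, replacing `my-username` with your npm username in `name` and with your GitHub username in the repository URL: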

```diff package.json theme={null}
 {
-  "name": "mcp-quickstart-ts",
-  "version": "1.0.0",
+  "name": "@my-username/mcp-weather-server",
+  "version": "1.0.1",
   "main": "index.js",
```

```diff package.json theme={null}
   "license": "ISC",
-  "description": "",
+  "repository": {
+    "type": "git",
+    "url": "https://github.com/my-username/mcp-weather-server.git"
+  },
+  "description": "An MCP server for weather information.",
   "devDependencies": {
```

## Step 1: Add verification information to the package

The MCP Registry verifies that a server's underlying package matches its metadata. For npm packages, this requires adding an `mcpName` property to `package.json`:

```diff package.json theme={null}
 {
   "name": "@my-username/mcp-weather-server",
   "version": "1.0.1",
+  "mcpName": "io.github.my-username/weather",
   "main": "index.js",
```

The value of `mcpName` will be your server's name in the MCP Registry.

Because we are using GitHub-based authentication, `mcpName` **must** start with `io.github.my-username/`, where `my-username` is your GitHub username.
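
The naming rule can be sketched as a small prefix check. The `matchesGithubNamespace` helper is hypothetical:

```typescript
// Hypothetical helper: checks that mcpName sits under the user's GitHub namespace.
function matchesGithubNamespace(mcpName: string, githubUser: string): boolean {
  const prefix = `io.github.${githubUser}/`;

  // Require the prefix plus a non-empty server name after the slash.
  return mcpName.startsWith(prefix) && mcpName.length > prefix.length;
}

console.log(matchesGithubNamespace("io.github.my-username/weather", "my-username")); // true
console.log(matchesGithubNamespace("io.github.someone-else/weather", "my-username")); // false
```

Including the trailing slash in the prefix keeps a name like `io.github.my-username-2/weather` from matching by accident.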

## Step 2: Publish the package

The MCP Registry hosts only metadata, not artifacts, so we must publish the package to npm before publishing the server to the MCP Registry.

From your server project directory, install dependencies and build the distribution files:

```bash theme={null}
# Install dependencies
npm install

# Build the distribution files
npm run build
```

Then follow npm's [publishing guide](https://docs.npmjs.com/creating-and-publishing-scoped-public-packages). In most cases, this means running the following commands:

```bash theme={null}
# If necessary, authenticate to npm
npm adduser

# Publish the package
npm publish --access public
```

You can verify your package is published by visiting its npm URL, such as [https://www.npmjs.com/package/@my-username/mcp-weather-server](https://www.npmjs.com/package/@my-username/mcp-weather-server).
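
It is also worth confirming that the published version includes `mcpName`. The following is a minimal sketch, assuming Node.js 18 or later (for the global `fetch`) and assuming the npm registry's package document lists each version's `package.json` fields under `versions`. All helper and type names are hypothetical:

```typescript
// Assumption: the package document exposes package.json fields per version.
interface PackageDocument {
  versions: Record<string, { mcpName?: string }>;
}

// Hypothetical helper: builds the npm registry URL, escaping the scope slash.
function packageDocumentUrl(packageName: string): string {
  return `https://registry.npmjs.org/${packageName.replace("/", "%2F")}`;
}

// Hypothetical helper: returns undefined if the version or the field is missing.
function readMcpName(doc: PackageDocument, version: string): string | undefined {
  return doc.versions[version]?.mcpName;
}

// Hypothetical helper: downloads the document and reads mcpName for one version.
async function fetchPublishedMcpName(
  packageName: string,
  version: string,
): Promise<string | undefined> {
  const response = await fetch(packageDocumentUrl(packageName));
  if (!response.ok) {
    throw new Error(`npm registry returned HTTP ${response.status}`);
  }
  return readMcpName((await response.json()) as PackageDocument, version);
}

console.log(packageDocumentUrl("@my-username/mcp-weather-server"));
// https://registry.npmjs.org/@my-username%2Fmcp-weather-server
```

If `fetchPublishedMcpName("@my-username/mcp-weather-server", "1.0.1")` resolves to `undefined`, add `mcpName`, bump the version, and publish again, since npm does not allow reusing a version number.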

## Step 3: Install `mcp-publisher`

Install the `mcp-publisher` CLI tool using a pre-built binary (macOS/Linux or Windows) or [Homebrew](https://brew.sh). Run only the commands for the method you choose:

```bash macOS/Linux theme={null}
curl -L "https://github.com/modelcontextprotocol/registry/releases/latest/download/mcp-publisher_$(uname -s | tr '[:upper:]' '[:lower:]')_$(uname -m | sed 's/x86_64/amd64/;s/aarch64/arm64/').tar.gz" | tar xz mcp-publisher && sudo mv mcp-publisher /usr/local/bin/
```

```powershell Windows theme={null}
$arch = if ([System.Runtime.InteropServices.RuntimeInformation]::ProcessArchitecture -eq "Arm64") { "arm64" } else { "amd64" }; Invoke-WebRequest -Uri "https://github.com/modelcontextprotocol/registry/releases/latest/download/mcp-publisher_windows_$arch.tar.gz" -OutFile "mcp-publisher.tar.gz"; tar xf mcp-publisher.tar.gz mcp-publisher.exe; rm mcp-publisher.tar.gz
# Move mcp-publisher.exe to a directory in your PATH
```

```bash Homebrew theme={null}
brew install mcp-publisher
```
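
Both binary install commands build a download URL of the form `mcp-publisher_<os>_<arch>.tar.gz`. Here is a minimal sketch of the same mapping, using Node.js platform and architecture names as input. The `releaseAssetUrl` helper is hypothetical:

```typescript
// Hypothetical helper: maps Node.js platform/arch names to a release asset URL.
function releaseAssetUrl(platform: string, arch: string): string {
  const osNames: Record<string, string> = { darwin: "darwin", linux: "linux", win32: "windows" };
  const archNames: Record<string, string> = { x64: "amd64", arm64: "arm64" };

  const assetOs = osNames[platform];
  const assetArch = archNames[arch];
  if (!assetOs || !assetArch) {
    throw new Error(`No known asset for ${platform}/${arch}`);
  }

  const base = "https://github.com/modelcontextprotocol/registry/releases/latest/download";
  return `${base}/mcp-publisher_${assetOs}_${assetArch}.tar.gz`;
}

console.log(releaseAssetUrl("linux", "x64"));
// https://github.com/modelcontextprotocol/registry/releases/latest/download/mcp-publisher_linux_amd64.tar.gz
```

In a Node.js script, pass `process.platform` and `process.arch` to get the URL for the current machine.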

Verify that `mcp-publisher` is correctly installed by running:

```bash theme={null}
mcp-publisher --help
```

You should see output like:

```text Output theme={null}
MCP Registry Publisher Tool

Usage:
  mcp-publisher <command> [arguments]

Commands:
  init          Create a server.json file template
  login         Authenticate with the registry
  logout        Clear saved authentication
  publish       Publish server.json to the registry
  status        Update the status of a server version
  validate      Validate server.json without publishing

Use 'mcp-publisher <command> --help' for more information about a command.
```

## Step 4: Create `server.json`

The `mcp-publisher init` command generates a `server.json` template and fills in some fields from your project.

The Registry limits the `description` field to 100 characters. Keep the description focused on what the server does; longer descriptions fail validation.
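
A quick local check can catch an overlong description before you publish. In this sketch, the `charactersOverLimit` helper is hypothetical:

```typescript
const MAX_DESCRIPTION_LENGTH = 100;

// Hypothetical helper: returns how many characters must be trimmed (0 if none).
function charactersOverLimit(description: string): number {
  return Math.max(0, Array.from(description).length - MAX_DESCRIPTION_LENGTH);
}

console.log(charactersOverLimit("An MCP server for weather information.")); // 0
console.log(charactersOverLimit("x".repeat(112))); // 12
```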

In your server project directory, run `mcp-publisher init`:

```bash theme={null}
mcp-publisher init
```

Open the generated `server.json` file. Its contents should look like:

```json server.json theme={null}
{
  "$schema": "https://static.modelcontextprotocol.io/schemas/2025-12-11/server.schema.json",
  "name": "io.github.my-username/weather",
  "description": "An MCP server for weather information.",
  "repository": {
    "url": "https://github.com/my-username/mcp-weather-server",
    "source": "github"
  },
  "version": "1.0.1",
  "packages": [
    {
      "registryType": "npm",
      "identifier": "@my-username/mcp-weather-server",
      "version": "1.0.1",
      "transport": {
        "type": "stdio"
      },
      "environmentVariables": [
        {
          "description": "Your API key for the service",
          "isRequired": true,
          "format": "string",
          "isSecret": true,
          "name": "YOUR_API_KEY"
        }
      ]
    }
  ]
}
```

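Edit the contents as necessary. For example, if your server does not need an API key, remove the placeholder `environmentVariables` entry: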

```diff server.json theme={null}
 {
   "$schema": "https://static.modelcontextprotocol.io/schemas/2025-12-11/server.schema.json",
   "name": "io.github.my-username/weather",
   "description": "An MCP server for weather information.",
   "repository": {
     "url": "https://github.com/my-username/mcp-weather-server",
     "source": "github"
   },
   "version": "1.0.1",
   "packages": [
     {
       "registryType": "npm",
       "identifier": "@my-username/mcp-weather-server",
       "version": "1.0.1",
       "transport": {
         "type": "stdio"
-      },
-      "environmentVariables": [
-        {
-          "description": "Your API key for the service",
-          "isRequired": true,
-          "format": "string",
-          "isSecret": true,
-          "name": "YOUR_API_KEY"
-        }
-      ]
+      }
     }
   ]
 }
```

The `name` property in `server.json` **must** match the `mcpName` property in `package.json`.
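
Here is a minimal sketch of a consistency check between the two files. The `name`/`mcpName` comparison is the documented requirement; the package identifier and version comparisons are extra checks assumed from the examples in this tutorial. The types and the `findMismatches` helper are hypothetical:

```typescript
// Hypothetical types covering only the fields this check reads.
interface PackageJson {
  name: string;
  version: string;
  mcpName?: string;
}

interface ServerJson {
  name: string;
  packages?: { registryType: string; identifier: string; version: string }[];
}

// Hypothetical helper: returns a list of problems (empty if none were found).
function findMismatches(pkg: PackageJson, server: ServerJson): string[] {
  const problems: string[] = [];

  // Documented requirement: name must match mcpName.
  if (server.name !== pkg.mcpName) {
    problems.push("server.json name does not match package.json mcpName");
  }

  // Assumption: the npm entry should point at this package and its current version.
  const entry = server.packages?.find(
    (p) => p.registryType === "npm" && p.identifier === pkg.name,
  );
  if (!entry) {
    problems.push("no npm package entry matches package.json name");
  } else if (entry.version !== pkg.version) {
    problems.push("npm package entry version does not match package.json version");
  }

  return problems;
}

const examplePackage: PackageJson = {
  name: "@my-username/mcp-weather-server",
  version: "1.0.1",
  mcpName: "io.github.my-username/weather",
};

const exampleServer: ServerJson = {
  name: "io.github.my-username/weather",
  packages: [
    { registryType: "npm", identifier: "@my-username/mcp-weather-server", version: "1.0.1" },
  ],
};

console.log(findMismatches(examplePackage, exampleServer)); // []
```

Returning every problem at once, rather than throwing on the first, lets you fix both files in a single pass.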

> [!NOTE]
>
> For a [remote-only server](#remote-only-servers), `mcp-publisher init` still generates a `packages` entry. Replace the `packages` array with a `remotes` array, as shown in the remote-only example above.
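
That replacement can be sketched as a small transformation. The `toRemoteOnly` helper and its types are hypothetical, and the sketch assumes a single `streamable-http` endpoint:

```typescript
// Hypothetical type: other server.json fields pass through untouched.
interface ServerJson {
  name: string;
  packages?: unknown[];
  remotes?: { type: string; url: string }[];
  [key: string]: unknown;
}

// Hypothetical helper: drops `packages` and sets `remotes` on a copy of the input.
// Assumption: the server exposes one streamable-http endpoint.
function toRemoteOnly(server: ServerJson, url: string): ServerJson {
  const { packages: _packages, ...rest } = server;
  return { ...rest, remotes: [{ type: "streamable-http", url }] };
}

const generated: ServerJson = {
  name: "io.github.my-username/weather",
  version: "1.0.0",
  packages: [{ registryType: "npm" }],
};

console.log(JSON.stringify(toRemoteOnly(generated, "https://weather.example.com/mcp")));
// {"name":"io.github.my-username/weather","version":"1.0.0","remotes":[{"type":"streamable-http","url":"https://weather.example.com/mcp"}]}
```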

## Step 5: Authenticate with the MCP Registry

This tutorial uses GitHub-based authentication.

Run the `mcp-publisher login` command with the `github` method to start the login:

```bash theme={null}
mcp-publisher login github
```

You should see output like:

```text Output theme={null}
Logging in with github...

To authenticate, please:
1. Go to: https://github.com/login/device
2. Enter code: ABCD-1234
3. Authorize this application
Waiting for authorization...
```

Visit the link, enter the code printed in the terminal (e.g., `ABCD-1234` in the output above), and follow the prompts to authorize the application. Then return to the terminal, where you should see output like:

```text Output theme={null}
Successfully authenticated!
✓ Successfully logged in
```
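
The link-and-code prompt resembles the OAuth 2.0 device authorization flow (RFC 8628), in which a client polls until you approve the request in the browser. The sketch below shows that generic polling loop to illustrate the "Waiting for authorization..." phase. It is not the `mcp-publisher` implementation; all names are hypothetical and the server replies are simulated:

```typescript
// Hypothetical result type using error codes defined by RFC 8628.
type PollResult =
  | { token: string }
  | { error: "authorization_pending" | "slow_down" | "access_denied" | "expired_token" };

// Hypothetical helper: waits, polls, and repeats until a token or a fatal error arrives.
async function waitForToken(
  poll: () => Promise<PollResult>,
  sleep: (seconds: number) => Promise<void>,
  intervalSeconds: number,
): Promise<string> {
  let interval = intervalSeconds;
  while (true) {
    await sleep(interval);
    const result = await poll();
    if ("token" in result) {
      return result.token;
    }
    if (result.error === "slow_down") {
      interval += 5; // RFC 8628: add 5 seconds to the polling interval
    } else if (result.error !== "authorization_pending") {
      throw new Error(`Login failed: ${result.error}`);
    }
  }
}

// Simulated replies and an instant sleep that records each requested wait.
const replies: PollResult[] = [
  { error: "authorization_pending" },
  { error: "slow_down" },
  { token: "example-token" },
];
const waits: number[] = [];

waitForToken(
  async () => replies.shift()!,
  async (seconds) => {
    waits.push(seconds);
  },
  5,
).then((token) => console.log(token, waits.join(","))); // example-token 5,5,10
```

Under this flow the code is short-lived, so if it expires before you authorize, run `mcp-publisher login github` again.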

## Step 6: Publish to the MCP Registry

Optionally, run `mcp-publisher validate` first to check `server.json` without publishing. Then publish your server to the MCP Registry using the `mcp-publisher publish` command:

```bash theme={null}
mcp-publisher publish
```

You should see output like:

```text Output theme={null}
Publishing to https://registry.modelcontextprotocol.io...
✓ Successfully published
✓ Server io.github.my-username/weather version 1.0.1
```

You can verify that your server is published by searching for it using the MCP Registry API:

```bash theme={null}
curl "https://registry.modelcontextprotocol.io/v0.1/servers?search=io.github.my-username/weather"
```

You should see your server's metadata in the search results JSON:

```text Output theme={null}
{"servers":[{ ... "name":"io.github.my-username/weather" ... }]}
```
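
The same check can be scripted. This minimal sketch assumes Node.js 18 or later (for the global `fetch`). Because the sample output abbreviates each entry, it searches for a matching `name` at any depth instead of assuming a particular nesting. All helper names are hypothetical:

```typescript
// Hypothetical helper: builds the search URL with the query value escaped.
function searchUrl(serverName: string): string {
  const url = new URL("https://registry.modelcontextprotocol.io/v0.1/servers");
  url.searchParams.set("search", serverName);
  return url.toString();
}

// Hypothetical helper: looks for an exact `name` match anywhere in the JSON.
// Assumption: the nesting of each entry is unknown, so the search is recursive.
function containsName(value: unknown, serverName: string): boolean {
  if (typeof value !== "object" || value === null) {
    return false;
  }
  const record = value as Record<string, unknown>;
  return (
    record.name === serverName ||
    Object.values(record).some((child) => containsName(child, serverName))
  );
}

// Hypothetical helper: queries the Registry and reports whether the name appears.
async function isPublished(serverName: string): Promise<boolean> {
  const response = await fetch(searchUrl(serverName));
  if (!response.ok) {
    throw new Error(`Registry returned HTTP ${response.status}`);
  }
  return containsName(await response.json(), serverName);
}

console.log(searchUrl("io.github.my-username/weather"));
// https://registry.modelcontextprotocol.io/v0.1/servers?search=io.github.my-username%2Fweather
```

Calling `isPublished("io.github.my-username/weather")` compares names exactly, so a similarly named server in the results does not count as a match.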

## Troubleshooting

| Error Message | Action |
| - | - |
| "Registry validation failed for package" | Ensure your package includes the required ownership-verification marker for its package type. For npm this is `mcpName` in `package.json`; for PyPI and NuGet it is an `mcp-name: <server-name>` line (or HTML comment) in the package README; for other types see [Package Types](./package-types). |
| "Invalid or expired Registry JWT token" | Re-authenticate by running `mcp-publisher login github`. |
| "You do not have permission to publish this server" | Your authentication method doesn't match your server's namespace format. With GitHub auth, your server name must start with `io.github.your-username/`. |
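
For PyPI and NuGet packages, the README marker from the first row can be checked locally. In this sketch, the `hasReadmeMarker` helper is hypothetical, and it looks for the marker alone on its line (plain or inside a single-line HTML comment):

```typescript
// Hypothetical helper: looks for `mcp-name: <server-name>` in README text.
// Matches the marker alone on its line, optionally wrapped in <!-- -->.
function hasReadmeMarker(readme: string, serverName: string): boolean {
  const marker = `mcp-name: ${serverName}`;
  return readme.split(/\r?\n/).some((line) => {
    // Strip surrounding whitespace and any HTML comment delimiters.
    const text = line.trim().replace(/^<!--\s*/, "").replace(/\s*-->$/, "");
    return text === marker;
  });
}

const readmeText = "# Weather\n\n<!-- mcp-name: io.github.my-username/weather -->\n";
console.log(hasReadmeMarker(readmeText, "io.github.my-username/weather")); // true
```

The HTML comment form keeps the marker hidden; PyPI and NuGet preserve HTML comments in their README rendering.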

## Next Steps

* Learn about [support for other package types](./package-types).
* Learn about [support for remote servers](./remote-servers).
* Learn how to [use other authentication methods](./authentication), such as [DNS authentication](./authentication#dns-authentication), which enables custom domains for server name prefixes.
* Learn how to [automate publishing with GitHub Actions](./github-actions).