# MCP Registry Aggregators
Source: https://modelcontextprotocol.io/registry/registry-aggregators

> [!NOTE]
>
> The MCP Registry is currently in preview. Breaking changes or data resets may occur before general availability. If you encounter any issues, please report them on [GitHub](https://github.com/modelcontextprotocol/registry/issues).

Aggregators are downstream consumers of the MCP Registry that add value on top of its data, such as a server marketplace that provides user ratings and security scanning.

The MCP Registry provides an unauthenticated, read-only REST API that aggregators can use to populate their own data stores. Aggregators are expected to scrape it on a regular but infrequent basis (e.g., once per hour) and persist the results themselves, because the MCP Registry **does not provide uptime or data durability guarantees**.

## Consuming the MCP Registry REST API

The base URL for the MCP Registry REST API is `https://registry.modelcontextprotocol.io`. It supports the following endpoints:

* [`GET /v0.1/servers`](https://registry.modelcontextprotocol.io/docs#/operations/list-servers-v0.1) — List all servers.
* [`GET /v0.1/servers/{serverName}/versions`](https://registry.modelcontextprotocol.io/docs#/operations/get-server-versions-v0.1) — List all versions of a server.
* [`GET /v0.1/servers/{serverName}/versions/{version}`](https://registry.modelcontextprotocol.io/docs#/operations/get-server-version-v0.1) — Get a specific version of a server. Use the special version `latest` to get the latest version of the server.

> [!WARNING]
>
> URL path parameters such as `serverName` and `version` **must** be URL-encoded. For example, `io.modelcontextprotocol/everything` must be encoded as `io.modelcontextprotocol%2Feverything`.
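
As a minimal sketch of this encoding rule, the following Python snippet builds the URL for a single server version. The `version_url` helper is hypothetical; the base URL, path, and `latest` value come from the endpoint list.

```python
from urllib.parse import quote

BASE_URL = "https://registry.modelcontextprotocol.io"


def version_url(server_name: str, version: str = "latest") -> str:
    """Build the URL for one server version (hypothetical helper)."""
    # quote() leaves "/" untouched by default; safe="" forces it to be encoded.
    name_part = quote(server_name, safe="")
    version_part = quote(version, safe="")
    return f"{BASE_URL}/v0.1/servers/{name_part}/versions/{version_part}"


print(version_url("io.modelcontextprotocol/everything"))
# https://registry.modelcontextprotocol.io/v0.1/servers/io.modelcontextprotocol%2Feverything/versions/latest
```

Without the encoding, the `/` inside the server name would be read as an extra path separator.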

Aggregators will most likely scrape the `GET /v0.1/servers` endpoint.

### Pagination

The `GET /v0.1/servers` endpoint supports cursor-based pagination.

For example, fetch the first page by setting the page size with the `limit` query parameter:

```bash theme={null}
curl "https://registry.modelcontextprotocol.io/v0.1/servers?limit=100"
```

```jsonc Output highlight={5} theme={null}
{
  "servers": [
    /* ... */
  ],
  "metadata": {
    "count": 100,
    "nextCursor": "com.example/my-server:1.0.0",
  },
}
```

To fetch each subsequent page, pass the `nextCursor` value from the previous response as the `cursor` query parameter:

```bash theme={null}
curl "https://registry.modelcontextprotocol.io/v0.1/servers?limit=100&cursor=com.example/my-server:1.0.0"
```
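
A full crawl repeats this request until the pages run out. The sketch below shows one way to write that loop, following every `nextCursor` until a response provides none. The `get_json` and `iter_servers` helpers and the 30-second timeout are illustrative choices, not part of the registry API.

```python
import json
from typing import Callable, Iterator
from urllib.parse import urlencode
from urllib.request import urlopen

SERVERS_URL = "https://registry.modelcontextprotocol.io/v0.1/servers"


def get_json(url: str) -> dict:
    """Fetch a URL and parse the body as JSON (hypothetical helper)."""
    with urlopen(url, timeout=30) as response:  # Timeout is an arbitrary choice.
        return json.load(response)


def iter_servers(
    limit: int = 100, fetch: Callable[[str], dict] = get_json
) -> Iterator[dict]:
    """Yield every entry across all pages (hypothetical helper)."""
    params = {"limit": str(limit)}
    while True:
        # urlencode() percent-encodes the cursor, including "/" and ":".
        page = fetch(f"{SERVERS_URL}?{urlencode(params)}")
        yield from page["servers"]
        cursor = page.get("metadata", {}).get("nextCursor")
        # Stop when the response provides no nextCursor to follow.
        if cursor is None:
            return
        params["cursor"] = cursor
```

Iterating with `for entry in iter_servers():` holds only one page in memory at a time. The loop passes the cursor back unchanged rather than parsing it, so it does not depend on the cursor's format.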

### Filtering by Update Time

The `GET /v0.1/servers` endpoint can restrict its results to servers that have been updated since a given timestamp.

For example, fetch the servers updated since 2025-10-23 by passing an `updated_since` query parameter in [RFC 3339](https://datatracker.ietf.org/doc/html/rfc3339) date-time format:

```bash theme={null}
curl "https://registry.modelcontextprotocol.io/v0.1/servers?updated_since=2025-10-23T00:00:00.000Z"
```
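
When the timestamp comes from code rather than a literal, it has to be formatted first. This is a small sketch that produces the same UTC, millisecond-precision form as the `curl` example; the `to_rfc3339` and `updated_since_url` helpers are hypothetical.

```python
from datetime import datetime, timezone
from urllib.parse import urlencode

SERVERS_URL = "https://registry.modelcontextprotocol.io/v0.1/servers"


def to_rfc3339(moment: datetime) -> str:
    """Format a timezone-aware datetime as UTC RFC 3339 (hypothetical helper)."""
    if moment.tzinfo is None:
        raise ValueError("timestamp must be timezone-aware")
    utc = moment.astimezone(timezone.utc)
    # isoformat() writes UTC as "+00:00"; "Z" is the equivalent short form.
    return utc.isoformat(timespec="milliseconds").replace("+00:00", "Z")


def updated_since_url(moment: datetime) -> str:
    """Build a filtered list URL (hypothetical helper)."""
    return f"{SERVERS_URL}?{urlencode({'updated_since': to_rfc3339(moment)})}"


print(to_rfc3339(datetime(2025, 10, 23, tzinfo=timezone.utc)))
# 2025-10-23T00:00:00.000Z
```

Rejecting naive datetimes avoids silently shifting the filter by the local UTC offset.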

### Efficient Synchronization

After the initial paginated download, use `updated_since` for subsequent syncs instead of downloading the entire registry again:

* Keep the same timestamp while following every `nextCursor`, and save a new checkpoint only after all pages have been applied successfully.
* Keep a small overlap between sync windows and deduplicate by server name and version so retries and timestamp boundaries do not lose updates.
* Incremental results include deleted servers; apply those status changes to your local copy too.
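
These synchronization rules can be sketched as a single function. It assumes a hypothetical `fetch_page` callable that performs the `GET /v0.1/servers` request and returns entries already flattened to top-level `name`, `version`, and `status` keys (the raw response may nest them differently). The five-minute overlap, the in-memory `store`, and the empty-`nextCursor` stop condition are also assumptions.

```python
from datetime import datetime, timedelta, timezone
from typing import Callable

OVERLAP = timedelta(minutes=5)  # Assumption: tune to your sync interval.


def sync(
    store: dict,
    checkpoint: datetime,
    fetch_page: Callable[[dict], dict],  # Hypothetical HTTP wrapper.
) -> datetime:
    """Apply all updates since `checkpoint` and return the next checkpoint."""
    # Record the start time so updates made during this run are fetched next time.
    started = datetime.now(timezone.utc)
    window_start = (checkpoint - OVERLAP).astimezone(timezone.utc)
    since = window_start.isoformat(timespec="milliseconds").replace("+00:00", "Z")

    cursor = None
    while True:
        # The same timestamp is sent with every page of this run.
        params = {"updated_since": since}
        if cursor:
            params["cursor"] = cursor
        page = fetch_page(params)
        for record in page["servers"]:
            # Assumption: flattened records. Keying by (name, version)
            # deduplicates, and overwriting applies status changes.
            store[(record["name"], record["version"])] = record
        cursor = page.get("metadata", {}).get("nextCursor")
        if not cursor:  # Assumption: missing or empty means last page.
            return started
```

The caller saves the returned value as the new checkpoint. If any page fails, the exception propagates before a value is returned, so the next run repeats the same window and the keyed writes make the replay harmless.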

Use a client that negotiates and decodes HTTP compression, for example `curl --compressed`. Persist results locally rather than repeating a full crawl for each user request. If a request fails or is rate limited, retry that request with backoff instead of starting new full downloads in parallel.
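
One possible way to combine compression and retries is shown below, using exponential backoff with random jitter. The `fetch_json` helper, the set of retryable status codes, the attempt count, the timeout, and the choice of gzip are assumptions for illustration rather than registry requirements.

```python
import gzip
import json
import random
import time
from urllib.error import HTTPError
from urllib.request import Request, urlopen

# Assumption: rate limiting and transient server errors are worth retrying.
RETRYABLE = {429, 500, 502, 503, 504}


def fetch_json(url: str, attempts: int = 5, opener=urlopen, sleep=time.sleep) -> dict:
    """Fetch JSON with gzip support and retries (hypothetical helper)."""
    request = Request(url, headers={"Accept-Encoding": "gzip"})
    for attempt in range(attempts):
        is_last = attempt == attempts - 1
        try:
            with opener(request, timeout=30) as response:
                body = response.read()
                # urllib does not decompress responses, so decode gzip here.
                if response.headers.get("Content-Encoding") == "gzip":
                    body = gzip.decompress(body)
                return json.loads(body)
        except HTTPError as error:
            if error.code not in RETRYABLE or is_last:
                raise
        except OSError:  # Connection failures and timeouts.
            if is_last:
                raise
        # Wait a random time of up to 1, 2, 4, ... seconds before retrying.
        sleep(random.uniform(0, 2**attempt))
    raise ValueError("attempts must be at least 1")
```

Retrying at the level of a single request lets a crawl resume from its current cursor. The jitter keeps clients that failed at the same moment from retrying in lockstep.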

## Server Status

Server metadata is generally immutable, except for the `status` field, which may change to a value such as `"deprecated"` or `"deleted"`. We recommend that aggregators keep their copy of each server's `status` up to date.

The `"deleted"` status typically indicates that a server has violated our permissive [moderation policy](./moderation-policy), suggesting the server might be spam, malware, or illegal. Aggregators may prefer to remove these servers from their index.
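
For an aggregator that chooses to remove deleted servers, status handling might look like this minimal sketch. The `apply_status` helper, the dictionary index, and the flat record shape (top-level `name`, `version`, and `status` keys) are assumptions.

```python
def apply_status(index: dict, record: dict) -> None:
    """Update the local index from one record (hypothetical helper)."""
    # Assumption: records are flattened to name, version, and status.
    key = (record["name"], record["version"])
    if record["status"] == "deleted":
        index.pop(key, None)  # No error if the entry was never indexed.
    else:
        index[key] = record  # Keeps other statuses, such as "deprecated", current.


index = {}
server = {"name": "com.example/my-server", "version": "1.0.0"}
apply_status(index, {**server, "status": "deprecated"})
print(len(index))  # 1
apply_status(index, {**server, "status": "deleted"})
print(len(index))  # 0
```

An alternative is to keep the deleted record in storage and hide it from search results, which preserves a trace of why the entry disappeared.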

## Acting as a Subregistry

A subregistry is an aggregator that also implements the [OpenAPI spec](https://github.com/modelcontextprotocol/registry/blob/main/docs/reference/api/openapi.yaml) defined by the MCP Registry. This allows clients, such as MCP host applications, to consume server metadata via a standardized interface.
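
As a rough sketch of one piece of that work, the function below builds a paginated response body with the same `servers` and `metadata` envelope that `GET /v0.1/servers` returns. The `list_servers` and `cursor_for` helpers, the flat record shape, the `name:version` cursor scheme, and omitting `nextCursor` on the last page are assumptions; the OpenAPI spec remains the reference for the exact schema.

```python
from bisect import bisect_right
from typing import Optional


def cursor_for(record: dict) -> str:
    """Assumed cursor scheme, modeled on "com.example/my-server:1.0.0"."""
    return f"{record['name']}:{record['version']}"


def list_servers(records: list, limit: int = 100, cursor: Optional[str] = None) -> dict:
    """Build one page of results (hypothetical helper, assumes limit >= 1)."""
    ordered = sorted(records, key=cursor_for)
    keys = [cursor_for(record) for record in ordered]
    # Resume at the first record that sorts after the cursor.
    start = bisect_right(keys, cursor) if cursor else 0
    page = ordered[start : start + limit]

    metadata: dict = {"count": len(page)}
    if start + limit < len(ordered):  # Assumption: omit nextCursor on the last page.
        metadata["nextCursor"] = cursor_for(page[-1])
    return {"servers": page, "metadata": metadata}
```

Resuming by sort key rather than by numeric offset means a cursor stays usable even if the record it names is removed between requests.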

The OpenAPI spec allows subregistries to inject custom metadata via the `_meta` field. For example, a subregistry could add user ratings, download counts, and security scan results:

```json server.json highlight={17-26} theme={null}
{
  "$schema": "https://static.modelcontextprotocol.io/schemas/2025-12-11/server.schema.json",
  "name": "io.github.username/email-integration-mcp",
  "title": "Email Integration",
  "description": "Send emails and manage email accounts",
  "version": "1.0.0",
  "packages": [
    {
      "registryType": "npm",
      "identifier": "@username/email-integration-mcp",
      "version": "1.0.0",
      "transport": {
        "type": "stdio"
      }
    }
  ],
  "_meta": {
    "com.example.subregistry/custom": {
      "user_rating": 4.5,
      "download_count": 12345,
      "security_scan": {
        "last_scanned": "2025-10-23T12:00:00Z",
        "vulnerabilities_found": 0
      }
    }
  }
}
```

We recommend placing custom metadata under a key that identifies the subregistry (e.g., `"com.example.subregistry/custom"` in the example above).
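
A minimal sketch of this convention follows. The `with_custom_meta` helper is hypothetical, and the key and sample values are reused from the `server.json` example.

```python
import copy

META_KEY = "com.example.subregistry/custom"  # Placeholder: use your own namespace.


def with_custom_meta(server: dict, custom: dict) -> dict:
    """Return a copy of `server` with subregistry metadata (hypothetical helper)."""
    result = copy.deepcopy(server)  # Leave the stored record unmodified.
    # setdefault() keeps any keys that already exist under "_meta".
    result.setdefault("_meta", {})[META_KEY] = custom
    return result


server = {"name": "io.github.username/email-integration-mcp", "version": "1.0.0"}
enriched = with_custom_meta(server, {"user_rating": 4.5, "download_count": 12345})
print(enriched["_meta"][META_KEY]["user_rating"])  # 4.5
```

Writing only to a namespaced key avoids collisions with `_meta` entries added by other parties.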