# Publishing Remote Servers
Source: https://modelcontextprotocol.io/registry/remote-servers

> [!NOTE]
>
> The MCP Registry is currently in preview. Breaking changes or data resets may occur before general availability. If you encounter any issues, please report them on [GitHub](https://github.com/modelcontextprotocol/registry/issues).

The MCP Registry supports remote MCP servers via the `remotes` property in `server.json`:

```json server.json highlight={7-12} theme={null}
{
  "$schema": "https://static.modelcontextprotocol.io/schemas/2025-12-11/server.schema.json",
  "name": "com.example/acme-analytics",
  "title": "ACME Analytics",
  "description": "Real-time business intelligence and reporting platform",
  "version": "2.0.0",
  "remotes": [
    {
      "type": "streamable-http",
      "url": "https://analytics.example.com/mcp"
    }
  ]
}
```

A remote server **MUST** be publicly accessible at its specified URL.

A server with only `remotes` does not need a `packages` entry, so the package ownership verification described in [Package Types](./package-types) does not apply.

## Ownership Verification

When you publish, the Registry verifies that you control the namespace in the server `name` using your [authentication method](./authentication). It does **not** verify that you control the remote URL, regardless of authentication method:

* With [GitHub authentication](./authentication#github-authentication), publishing a server named `io.github.my-username/weather` proves control of the `my-username` GitHub account, not of the domain serving the remote URL.
* With [DNS authentication](./authentication#dns-authentication) or [HTTP authentication](./authentication#http-authentication), publishing a server named `com.example/weather` proves control of `example.com`, but the Registry does not check that the remote URL is on `example.com`.

If your remote URL is on a domain you control, consider using DNS or HTTP authentication so the server name reflects that domain. This lets users see that the server name and remote URL belong to the same publisher.
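
Because the Registry does not compare the remote URL with the namespace, a consumer could perform that comparison itself. The following is a minimal sketch, assuming a domain-based namespace is the domain in reverse order (`com.example` for `example.com`) and that subdomains count as a match. The helper `url_matches_namespace` is hypothetical and not part of any Registry API.

```python
from urllib.parse import urlsplit


def url_matches_namespace(server_name: str, remote_url: str) -> bool:
    """Hypothetical helper: is the URL host on the domain named by the namespace?"""
    namespace = server_name.split("/", 1)[0].lower()

    # GitHub namespaces prove control of an account, not of a domain.
    if namespace.startswith("io.github."):
        return False

    # Assumption: "com.example" corresponds to the domain "example.com".
    domain = ".".join(reversed(namespace.split(".")))
    host = urlsplit(remote_url).hostname or ""

    # The leading dot keeps "notexample.com" from matching "example.com".
    return host == domain or host.endswith("." + domain)


print(url_matches_namespace("com.example/weather", "https://analytics.example.com/mcp"))  # True
print(url_matches_namespace("com.example/weather", "https://notexample.com/mcp"))  # False
```

A `False` result does not mean the listing is invalid; it only means the name and URL give no signal that they share a publisher.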

Multiple server names can reference the same remote URL. An existing listing does not reserve that URL or prevent another publisher from listing it under a namespace they control. Sharing a URL does not grant permission to publish, edit, or change the status of another publisher's listing.

Consumers should identify registry records by server name and version, not by remote URL. A URL lookup may match multiple server names, each with its own metadata, headers, and template variables. Do not merge configurations or infer publisher ownership or endorsement from a shared URL.
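
One way to follow this guidance is to key records by `(name, version)` and have URL lookups return every match instead of a single record. This is a minimal sketch; the helpers `index_servers` and `find_by_url`, the URL `https://weather.example.com/mcp`, and the version numbers are assumptions made for illustration.

```python
def index_servers(servers: list[dict]) -> dict[tuple[str, str], dict]:
    """Hypothetical helper: key each record by name and version, never by URL."""
    return {(s["name"], s["version"]): s for s in servers}


def find_by_url(index: dict[tuple[str, str], dict], url: str) -> list[tuple[str, str]]:
    """Hypothetical helper: return the key of every record that lists this URL."""
    return [
        key
        for key, server in index.items()
        if any(remote["url"] == url for remote in server.get("remotes", []))
    ]


# Illustrative data: two publishers list the same (assumed) URL.
shared_url = "https://weather.example.com/mcp"
index = index_servers([
    {
        "name": "com.example/weather",
        "version": "1.0.0",
        "remotes": [{"type": "streamable-http", "url": shared_url}],
    },
    {
        "name": "io.github.my-username/weather",
        "version": "1.0.0",
        "remotes": [{"type": "streamable-http", "url": shared_url}],
    },
])

print(len(find_by_url(index, shared_url)))  # 2
```

Returning keys keeps the records separate, so the caller has to pick one listing and use only that listing's headers and variables.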

## Transport Type

Remote servers should use the Streamable HTTP transport. The SSE transport is [deprecated](/specification/draft/deprecated), so publish an `"sse"` remote only to support existing clients. A server can offer both transports at once by listing each at its own URL.

Specify the transport by setting the `type` property of the `remotes` entry to either `"streamable-http"` or `"sse"`:

```json server.json highlight={9,13} theme={null}
{
  "$schema": "https://static.modelcontextprotocol.io/schemas/2025-12-11/server.schema.json",
  "name": "com.example/acme-analytics",
  "title": "ACME Analytics",
  "description": "Real-time business intelligence and reporting platform",
  "version": "2.0.0",
  "remotes": [
    {
      "type": "streamable-http",
      "url": "https://analytics.example.com/mcp"
    },
    {
      "type": "sse",
      "url": "https://analytics.example.com/sse"
    }
  ]
}
```
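
When a listing offers both transports, a client has to pick one. A minimal sketch, assuming the client prefers Streamable HTTP and falls back to SSE only when it must; the helper `choose_remote` and its `supported` parameter are hypothetical.

```python
from typing import Optional

# Assumed preference order: SSE comes last because it is deprecated.
TRANSPORT_PREFERENCE = ("streamable-http", "sse")


def choose_remote(remotes: list[dict], supported: set[str]) -> Optional[dict]:
    """Hypothetical helper: return the most preferred remote the client supports."""
    for transport in TRANSPORT_PREFERENCE:
        if transport not in supported:
            continue
        for remote in remotes:
            if remote["type"] == transport:
                return remote
    return None  # No transport in common.


remotes = [
    {"type": "streamable-http", "url": "https://analytics.example.com/mcp"},
    {"type": "sse", "url": "https://analytics.example.com/sse"},
]

print(choose_remote(remotes, {"streamable-http", "sse"})["url"])  # https://analytics.example.com/mcp
print(choose_remote(remotes, {"sse"})["url"])  # https://analytics.example.com/sse
```

Iterating over the preference list first makes the result independent of the order of entries in `remotes`.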

## URL Template Variables

Remote servers can define URL template variables using `{curly_braces}` notation and describe each one in the `variables` property. This lets a single server definition cover multiple endpoints, as in multi-tenant deployments:

```json server.json highlight={10-17} theme={null}
{
  "$schema": "https://static.modelcontextprotocol.io/schemas/2025-12-11/server.schema.json",
  "name": "com.example/acme-analytics",
  "title": "ACME Analytics",
  "description": "Real-time business intelligence and reporting platform",
  "version": "2.0.0",
  "remotes": [
    {
      "type": "streamable-http",
      "url": "https://{tenant_id}.analytics.example.com/mcp",
      "variables": {
        "tenant_id": {
          "description": "Your tenant identifier (e.g., 'us-cell1', 'emea-cell1')",
          "isRequired": true
        }
      }
    }
  ]
}
```

When configuring this server, users provide a `tenant_id` value, which replaces `{tenant_id}` in the URL to produce their endpoint (e.g., `https://us-cell1.analytics.example.com/mcp`).
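
The substitution step can be sketched as follows. The helper `resolve_url` is hypothetical, and percent-encoding each value is an assumption made here so that user input cannot add characters such as `/` or `@` to the URL; actual clients may handle this differently.

```python
import re
from urllib.parse import quote

# Matches one {variable} placeholder and captures its name.
PLACEHOLDER = re.compile(r"\{([^{}]+)\}")


def resolve_url(template: str, values: dict[str, str]) -> str:
    """Hypothetical helper: replace each {name} in the template with its value."""

    def substitute(match: re.Match) -> str:
        name = match.group(1)
        if name not in values:
            raise ValueError(f"missing value for URL variable: {name}")
        # Assumption: values are percent-encoded before insertion.
        return quote(values[name], safe="")

    return PLACEHOLDER.sub(substitute, template)


url = resolve_url("https://{tenant_id}.analytics.example.com/mcp", {"tenant_id": "us-cell1"})
print(url)  # https://us-cell1.analytics.example.com/mcp
```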

Variables support additional properties such as `default`, `choices`, and `isSecret`. This example uses `choices` and `default`:

```json server.json highlight={12-22} theme={null}
{
  "$schema": "https://static.modelcontextprotocol.io/schemas/2025-12-11/server.schema.json",
  "name": "com.example/multi-region-mcp",
  "title": "Multi-Region MCP",
  "description": "MCP server with regional endpoints",
  "version": "1.0.0",
  "remotes": [
    {
      "type": "streamable-http",
      "url": "https://api.example.com/{region}/mcp",
      "variables": {
        "region": {
          "description": "Deployment region",
          "isRequired": true,
          "choices": [
            "us-east-1",
            "eu-west-1",
            "ap-southeast-1"
          ],
          "default": "us-east-1"
        }
      }
    }
  ]
}
```
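
To show how these properties might interact, here is a minimal sketch of collecting variable values on the client. It assumes that user input overrides `default`, that `default` satisfies `isRequired`, and that `choices` is an exhaustive list; the helper `collect_values` is hypothetical.

```python
def collect_values(variables: dict[str, dict], user_input: dict[str, str]) -> dict[str, str]:
    """Hypothetical helper: merge user input with defaults and validate the result."""
    values = {}
    for name, spec in variables.items():
        # Assumption: user input takes precedence over the default.
        value = user_input.get(name, spec.get("default"))
        if value is None:
            if spec.get("isRequired", False):
                raise ValueError(f"{name} is required")
            continue  # Optional and unset.
        # Assumption: values outside `choices` are rejected.
        if "choices" in spec and value not in spec["choices"]:
            raise ValueError(f"{name} must be one of {spec['choices']}")
        values[name] = value
    return values


variables = {
    "region": {
        "isRequired": True,
        "choices": ["us-east-1", "eu-west-1", "ap-southeast-1"],
        "default": "us-east-1",
    }
}

print(collect_values(variables, {}))  # {'region': 'us-east-1'}
print(collect_values(variables, {"region": "eu-west-1"}))  # {'region': 'eu-west-1'}
```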

## HTTP Headers

To instruct MCP clients to send specific HTTP headers, add the `headers` property to the `remotes` entry:

```json server.json highlight={11-18} theme={null}
{
  "$schema": "https://static.modelcontextprotocol.io/schemas/2025-12-11/server.schema.json",
  "name": "com.example/acme-analytics",
  "title": "ACME Analytics",
  "description": "Real-time business intelligence and reporting platform",
  "version": "2.0.0",
  "remotes": [
    {
      "type": "streamable-http",
      "url": "https://analytics.example.com/mcp",
      "headers": [
        {
          "name": "X-API-Key",
          "description": "API key for authentication",
          "isRequired": true,
          "isSecret": true
        }
      ]
    }
  ]
}
```
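
A client could turn these declarations into request headers roughly as follows. This is a minimal sketch, assuming the user supplies values keyed by header name and that `isSecret` values should be masked in logs; the helpers `build_headers` and `redact`, the `***` mask, and the key value are hypothetical.

```python
def build_headers(specs: list[dict], user_input: dict[str, str]) -> dict[str, str]:
    """Hypothetical helper: build request headers from `headers` declarations."""
    headers = {}
    for spec in specs:
        name = spec["name"]
        if name in user_input:
            headers[name] = user_input[name]
        elif spec.get("isRequired", False):
            raise ValueError(f"missing required header: {name}")
    return headers


def redact(specs: list[dict], headers: dict[str, str]) -> dict[str, str]:
    """Hypothetical helper: return a copy with secret values masked for logging."""
    secret = {spec["name"] for spec in specs if spec.get("isSecret", False)}
    return {name: "***" if name in secret else value for name, value in headers.items()}


specs = [{"name": "X-API-Key", "isRequired": True, "isSecret": True}]
headers = build_headers(specs, {"X-API-Key": "placeholder-key"})  # Illustrative value.

print(redact(specs, headers))  # {'X-API-Key': '***'}
```

Note that the `server.json` example declares only the header's name, description, and flags; in this sketch, the key itself comes from the user.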

## Supporting Remote and Non-remote Installation

The `remotes` and `packages` properties can coexist in `server.json`, which lets MCP host applications choose their preferred installation method:

```json server.json highlight={7-22} theme={null}
{
  "$schema": "https://static.modelcontextprotocol.io/schemas/2025-12-11/server.schema.json",
  "name": "io.github.username/email-integration-mcp",
  "title": "Email Integration",
  "description": "Send emails and manage email accounts",
  "version": "1.0.0",
  "remotes": [
    {
      "type": "streamable-http",
      "url": "https://email.example.com/mcp"
    }
  ],
  "packages": [
    {
      "registryType": "npm",
      "identifier": "@example/email-integration-mcp",
      "version": "1.0.0",
      "transport": {
        "type": "stdio"
      }
    }
  ]
}
```
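
A host might make that choice as in this minimal sketch. The helper `choose_install` and its `prefer_remote` flag are hypothetical, and taking the first entry of each list is a simplifying assumption.

```python
def choose_install(server: dict, prefer_remote: bool) -> tuple[str, dict]:
    """Hypothetical helper: pick an install method, falling back to the other one."""
    order = ("remotes", "packages") if prefer_remote else ("packages", "remotes")
    for kind in order:
        entries = server.get(kind)
        if entries:
            return kind, entries[0]  # Assumption: the first entry is acceptable.
    raise ValueError("server lists no remotes or packages")


server = {
    "remotes": [{"type": "streamable-http", "url": "https://email.example.com/mcp"}],
    "packages": [{"registryType": "npm", "identifier": "@example/email-integration-mcp"}],
}

print(choose_install(server, prefer_remote=True)[0])  # remotes
print(choose_install(server, prefer_remote=False)[0])  # packages
```

The fallback means a listing with only `remotes` still resolves for a host that would otherwise prefer a package.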