# Official MCP Registry Terms of Service
Source: https://modelcontextprotocol.io/registry/terms-of-service

> [!NOTE]
>
> The MCP Registry is currently in preview. Breaking changes or data resets may occur before general availability. If you encounter any issues, please report them on [GitHub](https://github.com/modelcontextprotocol/registry/issues).

**Effective date: 2025-09-02**

## Overview

These terms (“Terms”) govern your access to and use of the official MCP Registry (the service hosted at [https://registry.modelcontextprotocol.io/](https://registry.modelcontextprotocol.io/) or a successor location) (“Registry”), including submissions or publications of MCP servers, references to MCP servers or to data about such servers and/or their developers (“Registry Data”), and related conduct. The Registry is intended to be a centralized repository of MCP servers developed by community members to facilitate easy access by AI applications.

These Terms are governed by the laws of the State of California.

## For All Users

1. No Warranties. The Registry is provided “as is” with no warranties of any kind. That means we don't guarantee the accuracy, completeness, safety, durability, or availability of the Registry, servers included in the registry, or Registry Data. In short, we’re also not responsible for any MCP servers or Registry Data, and we highly recommend that you evaluate each MCP server and its suitability for your intended use case(s) before deciding whether to use it.

2. Access and Use Requirements. To access or use the Registry, you must:
   1. Be at least 18 years old.
   2. Use the Registry, MCP servers in the Registry, and Registry Data only in ways that are legal under the applicable laws of the United States or other countries including the country in which you are a resident or from which you access and use the Registry, and not be barred from accessing or using the Registry under such laws. You will comply with all applicable law, regulation, and third party rights (including, without limitation, laws regarding the import or export of data or software, privacy, intellectual property, and local laws). You will not use the Registry, MCP servers, or Registry Data to encourage or promote illegal activity or the violation of third party rights or terms of service.
   3. Log in via method(s) approved by the Registry maintainers, which may involve using applications or other software owned by third parties.

3. Entity Use. If you are accessing or using the Registry on behalf of an entity, you represent and warrant that you have authority to bind that entity to these Terms. By accepting these Terms, you are doing so on behalf of that entity (and all references to “you” in these Terms refer to that entity).

4. Account Information. In order to access or use the Registry, you may be required to provide certain information (such as identification or contact details) as part of a registration process or in connection with your access or use of the Registry or MCP servers therein. Any information you give must be accurate and up-to-date, and you agree to inform us promptly of any updates. You understand that your use of the Registry may be monitored to ensure quality and verify your compliance with these Terms.

5. Feedback. You are under no obligation to provide feedback or suggestions. If you provide feedback or suggestions about the Registry or the Model Context Protocol, then we (and those we allow) may use such information without obligation to you.

6. Branding. Only use the term “Official MCP Registry” where it is clear it refers to the Registry, and does not imply affiliation, endorsement, or sponsorship. For example, you can permissibly say “Acme Inc. keeps its data up to date by automatically pulling data from the Official MCP Registry” or “This data comes from the Official MCP Registry,” but cannot say “This is the website for the Official MCP Registry,” “We’re the premier destination to view Official MCP Registry data,” or “We’ve partnered with the Official MCP Registry to provide this data.”

7. Modification. We may modify the Terms or any portion to, for example, reflect changes to the law or changes to the Model Context Protocol. We’ll post notice of modifications to the Terms to this website or a successor location. If you do not agree to the modified Terms, you should discontinue your access to and/or use of the Registry. Your continued access to and/or use of the Registry constitutes your acceptance of any modified Terms.

8. Additional Terms. Depending on your intended use case(s), you must also abide by applicable terms below.

## For MCP Developers

9. Prohibitions. By accessing and using the Registry, including by submitting MCP servers and/or Registry Data, you agree not to:
   1. Share malicious or harmful content, such as malware, even in good faith or for research purposes, or perform any action with the intent of introducing any viruses, worms, defects, Trojan horses, malware, or any items of a destructive nature;
   2. Defame, abuse, harass, stalk, or threaten others;
   3. Interfere with or disrupt the Registry or any associated servers or networks;
   4. Submit data with the intent of confusing or misleading others, including but not limited to via spam, posting off-topic marketing content, posting MCP servers in a way that falsely implies affiliation with or endorsement by a third party, or repeatedly posting the same or similar MCP servers under different names;
   5. Promote or facilitate unlawful online gambling or disruptive commercial messages or advertisements;
   6. Use the Registry for any activities where the use or failure of the Registry could lead to death, personal injury, or environmental damage;
   7. Use the Registry to process or store any data that is subject to the International Traffic in Arms Regulations maintained by the U.S. Department of State.

10. License. You agree that metadata about MCP servers you submit (e.g., schema name and description, URLs, identifiers) and other Registry Data are intended to be public and will be dedicated to the public domain under [CC0 1.0 Universal](https://creativecommons.org/publicdomain/zero/1.0/). By submitting such data, you agree that you have the legal right to make this dedication (i.e., you own the copyright to these submissions or have permission from the copyright owner(s) to do so) and intend to do so. You understand that this dedication is perpetual, irrevocable, and worldwide, and you waive any moral rights you may have in your contributions to the fullest extent permitted by law. This dedication applies only to Registry Data and not to packages in third-party registries that you might point to.

11. Privacy and Publicity. You understand that any MCP server metadata you publish may be made public. This includes personal data such as your GitHub username, domain name, or details from your server description. Moreover, you understand that others may process personal information included in your MCP server metadata. For example, subregistries might enrich this data by adding how many stars your GitHub repository has, or perform automated security scanning on your code. By publishing a server, you agree that others may engage in this sort of processing, and you waive rights you might have in some jurisdictions to access, rectify, erase, restrict, or object to such processing.