# Versioning Published MCP Servers
Source: https://modelcontextprotocol.io/registry/versioning

> [!NOTE]
>
> The MCP Registry is currently in preview. Breaking changes or data resets may occur before general availability. If you encounter any issues, please report them on [GitHub](https://github.com/modelcontextprotocol/registry/issues).

MCP servers **MUST** define a version string in `server.json`. For example:

```json server.json highlight={6} theme={null}
{
  "$schema": "https://static.modelcontextprotocol.io/schemas/2025-12-11/server.schema.json",
  "name": "io.github.username/email-integration-mcp",
  "title": "Email Integration",
  "description": "Send emails and manage email accounts",
  "version": "1.0.0",
  "packages": [
    {
      "registryType": "npm",
      "identifier": "@username/email-integration-mcp",
      "version": "1.0.0",
      "transport": {
        "type": "stdio"
      }
    }
  ]
}
```

The version string **MUST** be unique for each publication of the server. Once published, the version string (and other metadata) cannot be changed.
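
The following sketch models this rule with a hypothetical in-memory `InMemoryRegistry` class (not the MCP Registry's actual implementation or API). It assumes that a publication is identified by its `name` and `version` pair.

```python
import copy


class InMemoryRegistry:
    """Hypothetical stand-in for the registry, used only to model the rule."""

    def __init__(self):
        # Assumption: a publication is keyed by its (name, version) pair.
        self._entries = {}

    def publish(self, server):
        key = (server["name"], server["version"])
        if key in self._entries:
            raise ValueError(f"{key[0]} {key[1]} is already published")
        # Store a copy so later edits by the caller cannot alter the entry.
        self._entries[key] = copy.deepcopy(server)

    def get(self, name, version):
        return copy.deepcopy(self._entries[(name, version)])


registry = InMemoryRegistry()
server = {
    "name": "io.github.username/email-integration-mcp",
    "version": "1.0.0",
    "description": "Send emails",
}
registry.publish(server)

updated = {**server, "description": "Send emails and manage email accounts"}
try:
    registry.publish(updated)  # rejected: 1.0.0 already exists
except ValueError as err:
    print(err)

registry.publish({**updated, "version": "1.0.1"})  # accepted: new version
```

Even a description-only change therefore requires a new version string.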

## Version Format

The MCP Registry recommends [semantic versioning](https://semver.org/) but supports any version string format. When a server is published, the MCP Registry attempts to parse its version as a semantic version so it can be sorted, and marks the version as "latest" if appropriate. If parsing fails, the version is always marked as "latest".

> [!WARNING]
>
> If a server uses semantic version strings but publishes a new version that does *not* conform to semantic versioning, the new version will be marked as "latest" even if it would otherwise be sorted before the semantic version strings.
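
A minimal sketch of this "latest" selection is shown here; `parse` and `next_latest` are hypothetical helpers, not registry code. For brevity it recognizes only plain `MAJOR.MINOR.PATCH` versions (a full parser also accepts prerelease and build suffixes), and it does not cover publishing a semantic version after a non-semantic "latest" version, a case not specified above.

```python
import re

# Simplification: only plain MAJOR.MINOR.PATCH is recognized here.
RELEASE = re.compile(r"(0|[1-9]\d*)\.(0|[1-9]\d*)\.(0|[1-9]\d*)", re.ASCII)


def parse(version):
    """Return a sortable (major, minor, patch) tuple, or None if parsing fails."""
    match = RELEASE.fullmatch(version)
    return tuple(int(part) for part in match.groups()) if match else None


def next_latest(current, new):
    """Hypothetical helper: pick the "latest" version after publishing `new`."""
    if current is None:
        return new  # first publication
    new_key = parse(new)
    if new_key is None:
        return new  # an unparseable version always becomes "latest"
    current_key = parse(current)
    if current_key is None:
        raise NotImplementedError("case not covered by this sketch")
    return new if new_key > current_key else current


latest = None
history = []
for version in ["1.0.0", "2.0.0", "1.5.0", "v1.0"]:
    latest = next_latest(latest, version)
    history.append(latest)

print(history)  # ['1.0.0', '2.0.0', '2.0.0', 'v1.0']
```

Publishing `1.5.0` leaves `2.0.0` as "latest", but publishing `v1.0` displaces it because `v1.0` cannot be parsed.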

As an error prevention mechanism, the MCP Registry prohibits version strings that appear to refer to ranges of versions.

| Example | Type | Guidance |
| - | - | - |
| `1.0.0` | semantic version | **Recommended** |
| `2.1.3-alpha` | semantic prerelease | **Recommended** |
| `1.0.0-beta.1` | semantic prerelease | **Recommended** |
| `3.0.0-rc.2` | semantic prerelease | **Recommended** |
| `2025.11.25` | semantic date | Recommended |
| `2025.6.18` | semantic date | Recommended **(⚠️Caution: omit leading zeros⚠️)** |
| `2025.06.18` | non-semantic date | Allowed **(⚠️Caution: the leading zero makes it non-semantic⚠️)** |
| `2025-06-18` | non-semantic date | Allowed |
| `v1.0` | prefixed version | Allowed |
| `^1.2.3` | version range | Prohibited |
| `~1.2.3` | version range | Prohibited |
| `>=1.2.3` | version range | Prohibited |
| `<=1.2.3` | version range | Prohibited |
| `>1.2.3` | version range | Prohibited |
| `<1.2.3` | version range | Prohibited |
| `1.x` | version range | Prohibited |
| `1.2.*` | version range | Prohibited |
| `1 - 2` | version range | Prohibited |
| `1.2 \|\| 1.3` | version range | Prohibited |
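
The categories in this table can be approximated with a small pre-publish check. In this sketch, `classify` is a hypothetical helper, and its range pattern is a heuristic inferred from the examples above; the registry's actual detection rules may differ.

```python
import re

NUM = r"(?:0|[1-9]\d*)"  # semver numeric identifiers have no leading zeros
PRE = rf"(?:{NUM}|\d*[A-Za-z-][0-9A-Za-z-]*)"
BUILD = r"[0-9A-Za-z-]+"
SEMVER = re.compile(
    rf"{NUM}\.{NUM}\.{NUM}(?:-{PRE}(?:\.{PRE})*)?(?:\+{BUILD}(?:\.{BUILD})*)?",
    re.ASCII,
)

# Assumption: heuristic built from the table, not the registry's own rule.
# Matches a leading ^ ~ < >, a "||", a spaced hyphen, or an x/* component.
RANGE = re.compile(r"^[\^~<>]|\|\||\s-\s|(?:^|\.)[xX*](?:\.|$)")


def classify(version):
    """Hypothetical helper: return "semantic", "prohibited", or "allowed"."""
    if SEMVER.fullmatch(version):
        return "semantic"
    if RANGE.search(version):
        return "prohibited"
    return "allowed"


for version in ["1.0.0-beta.1", "2025.6.18", "2025.06.18", "v1.0", "^1.2.3", "1.x"]:
    print(version, classify(version))
```

Semantic versioning forbids leading zeros in numeric components, so a zero-padded date scheme parses as semantic on some dates (`2025.11.25`) but not on others (`2025.06.18`).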

## Best Practices

### Use Semantic Versioning

Use [semantic versioning](https://semver.org/) for version strings so that the MCP Registry can sort them when determining which version is "latest".

### Align Server Version with Package Version

For local servers, align the server version with the underlying package version to prevent confusion:

```json server.json highlight={2,7} theme={null}
{
  "version": "1.2.3",
  "packages": [
    {
      "registryType": "npm",
      "identifier": "@my-username/my-server",
      "version": "1.2.3",
      "transport": {
        "type": "stdio"
      }
    }
  ]
}
```

If there are multiple underlying packages, use the server version to indicate the overall release version:

```json server.json highlight={2,7,15} theme={null}
{
  "version": "1.3.0",
  "packages": [
    {
      "registryType": "npm",
      "identifier": "@my-username/my-server",
      "version": "1.3.0",
      "transport": {
        "type": "stdio"
      }
    },
    {
      "registryType": "nuget",
      "identifier": "MyUsername.MyServer",
      "version": "1.0.0",
      "transport": {
        "type": "stdio"
      }
    }
  ]
}
```
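
One way to catch accidental drift is a check that runs before publishing. The sketch below uses a hypothetical `check_alignment` helper and assumes that a prerelease suffix on the package version (such as `1.2.3-1` for package `1.2.3`) still counts as aligned.

```python
import json


def check_alignment(server):
    """Hypothetical helper: return a warning string, or None if aligned."""
    packages = server.get("packages", [])
    if len(packages) != 1:
        # With several packages the server version is the overall release
        # version, so there is no single package version to compare against.
        return None
    server_version = server["version"]
    package_version = packages[0]["version"]
    # Assumption: a prerelease suffix on the package version counts as aligned.
    if server_version == package_version or server_version.startswith(package_version + "-"):
        return None
    return f"server {server_version} differs from package {package_version}"


server = json.loads("""
{
  "version": "1.2.4",
  "packages": [
    {"registryType": "npm", "identifier": "@my-username/my-server", "version": "1.2.3"}
  ]
}
""")
print(check_alignment(server))  # server 1.2.4 differs from package 1.2.3
```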

### Align Server Version with Remote API Version

For remote servers with an API version, align the server version with the API version:

```json server.json highlight={2,6} theme={null}
{
  "version": "2.1.0",
  "remotes": [
    {
      "type": "streamable-http",
      "url": "https://api.myservice.com/mcp/v2.1"
    }
  ]
}
```
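
As a rough sketch, this alignment can be checked by comparing version components. The `matches_api_version` helper is hypothetical and assumes the API version is the last URL path segment in the form `v2.1`, as in the example above; other URL layouts would need different extraction logic.

```python
import re
from urllib.parse import urlparse


def matches_api_version(server_version, url):
    """Hypothetical helper: does the server version start with the API version?"""
    # Assumption: the API version is the last path segment, e.g. "v2.1".
    segment = urlparse(url).path.rstrip("/").rsplit("/", 1)[-1]
    match = re.fullmatch(r"v(\d+(?:\.\d+)*)", segment)
    if match is None:
        return True  # no API version in the URL, so nothing to align with
    api_parts = match.group(1).split(".")
    # Drop any prerelease or build suffix before comparing components.
    core = re.split(r"[-+]", server_version, maxsplit=1)[0]
    return core.split(".")[: len(api_parts)] == api_parts


url = "https://api.myservice.com/mcp/v2.1"
print(matches_api_version("2.1.0", url))   # True
print(matches_api_version("2.10.0", url))  # False
```

Comparing components rather than string prefixes avoids treating `2.10.0` as a match for `v2.1`.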

### Use Prerelease Versions for Registry-only Updates

If you expect to publish a server multiple times *without* changing the underlying package or remote URL (for example, to update other metadata), use semantic prerelease versions:

```json server.json highlight={2} theme={null}
{
  "version": "1.2.3-1",
  "packages": [
    {
      "registryType": "npm",
      "identifier": "@my-username/my-server",
      "version": "1.2.3",
      "transport": {
        "type": "stdio"
      }
    }
  ]
}
```

> [!WARNING]
>
> According to semantic versioning, prerelease versions such as `1.2.3-1` are sorted before regular semantic versions such as `1.2.3`. Therefore, if you publish a prerelease version *after* its corresponding regular version, the prerelease version will **not** be marked as "latest".
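
To make this ordering concrete, here is a minimal sketch of the semantic versioning precedence rules. The `precedence` helper is hypothetical and assumes its input is already a valid semantic version.

```python
def precedence(version):
    """Hypothetical sort key; assumes `version` is a valid semantic version."""
    # Build metadata (after "+") does not affect precedence.
    core, _, pre = version.split("+")[0].partition("-")
    numbers = tuple(int(part) for part in core.split("."))
    if not pre:
        return (numbers, 1, ())  # a regular version sorts after its prereleases
    # Numeric identifiers compare as integers and sort before alphanumeric ones.
    identifiers = tuple(
        (0, int(part), "") if part.isdigit() else (1, 0, part)
        for part in pre.split(".")
    )
    return (numbers, 0, identifiers)


versions = ["1.2.3", "1.2.3-10", "1.2.3-2", "1.2.3-1", "1.2.4-1"]
ordered = sorted(versions, key=precedence)
print(ordered)  # ['1.2.3-1', '1.2.3-2', '1.2.3-10', '1.2.3', '1.2.4-1']
```

For each registry-only update to be marked as "latest", start the sequence at `1.2.3-1` and keep incrementing the suffix rather than publishing `1.2.3` first.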

## Aggregator Recommendations

MCP Registry aggregators **SHOULD**:

1. Attempt to interpret versions as semantic versions when possible
2. Use the following version comparison rules:
   * If one version is marked as "latest", treat it as later
   * If both versions are valid semantic versions, use semantic versioning comparison rules
   * If neither version is a valid semantic version, compare their publication timestamps
   * If one version is a valid semantic version and the other is not, treat the semantic version as later
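
The rules above can be sketched as a comparator. The `Entry` type, its field names, the helper functions, and the sample entries are illustrative assumptions rather than the registry's API. The sketch also assumes the rules apply in the order listed, and that a more recent timestamp means a later version.

```python
import re
from dataclasses import dataclass
from datetime import datetime
from functools import cmp_to_key

NUM = r"0|[1-9]\d*"
PRE = rf"(?:{NUM}|\d*[A-Za-z-][0-9A-Za-z-]*)"
SEMVER = re.compile(
    rf"({NUM})\.({NUM})\.({NUM})(?:-({PRE}(?:\.{PRE})*))?"
    r"(?:\+[0-9A-Za-z-]+(?:\.[0-9A-Za-z-]+)*)?",
    re.ASCII,
)


@dataclass
class Entry:
    """Hypothetical record; field names are assumptions, not registry fields."""
    version: str
    published_at: datetime
    is_latest: bool = False


def semver_key(version):
    """Return a semver precedence key, or None if the version is not semantic."""
    match = SEMVER.fullmatch(version)
    if match is None:
        return None
    major, minor, patch, pre = match.groups()
    parts = pre.split(".") if pre else []
    ids = tuple((0, int(p), "") if p.isdigit() else (1, 0, p) for p in parts)
    # `pre is None` is True for regular versions, which outrank prereleases.
    return (int(major), int(minor), int(patch), pre is None, ids)


def compare(a, b):
    """Return 1 if `a` is later than `b`, -1 if earlier, and 0 if equal."""
    if a.is_latest != b.is_latest:
        return 1 if a.is_latest else -1
    key_a, key_b = semver_key(a.version), semver_key(b.version)
    if key_a is not None and key_b is not None:
        return (key_a > key_b) - (key_a < key_b)
    if key_a is None and key_b is None:
        # Assumption: the more recently published version is later.
        return (a.published_at > b.published_at) - (a.published_at < b.published_at)
    return 1 if key_a is not None else -1


# Illustrative sample data.
entries = [
    Entry("1.1.0-rc.1", datetime(2025, 4, 1)),
    Entry("2025-06-18", datetime(2025, 6, 18), is_latest=True),
    Entry("nightly", datetime(2025, 3, 1)),
    Entry("1.0.0", datetime(2025, 2, 1)),
    Entry("v1.0", datetime(2025, 1, 1)),
]
ordered = [e.version for e in sorted(entries, key=cmp_to_key(compare))]
print(ordered)  # ['v1.0', 'nightly', '1.0.0', '1.1.0-rc.1', '2025-06-18']
```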